---
title: C# SDK
url: https://platform.claude.com/docs/en/cli-sdks-libraries/sdks/csharp
description: Install and configure the Anthropic C# SDK for .NET applications with IChatClient integration
---

The Anthropic C# SDK provides convenient access to the Claude API from applications written in C#.

<Info>
  This page covers what’s specific to the C# SDK. To use Claude’s features, such as tools and structured outputs, see the guides in the [Features overview](https://platform.claude.com/docs/en/build-with-claude/overview). For every API method and parameter, see the [C# API Reference](https://platform.claude.com/docs/en/api/csharp).
</Info>

<Warning>
  Starting with version 10, the `Anthropic` package is the official Anthropic SDK for C#. Versions 3.X and earlier of the package were the community-built tryAGI SDK, which has moved to [`tryAGI.Anthropic`](https://www.nuget.org/packages/tryagi.Anthropic/). To keep using that client in your project, update your package reference to `tryAGI.Anthropic`.
</Warning>

## Installation

Install the package from [NuGet](https://www.nuget.org/packages/Anthropic):

```bash
dotnet add package Anthropic
```

## Requirements

This library requires .NET Standard 2.0 or later. Some examples on this page use collection expressions (`[...]`), which require C# 12 or later.

## Usage

```csharp
using System;
using Anthropic;
using Anthropic.Models.Messages;

AnthropicClient client = new();

MessageCreateParams parameters = new()
{
    MaxTokens = 1024,
    Messages = [new UserMessageParam { Content = "Hello, Claude" }],
    Model = Model.ClaudeOpus5_6,
};

var message = await client.Messages.Create(parameters);

foreach (var block in message.Content)
{
    if (block.TryPickText(out var textBlock))
    {
        Console.WriteLine(textBlock.Text);
    }
}
```

For authentication options, including Workload Identity Federation, see [Authentication](https://platform.claude.com/docs/en/manage-claude/authentication). If your API key is a [personal or service account key](https://platform.claude.com/docs/en/manage-claude/api-keys#key-types) scoped to the organization, set the workspace ID in the `anthropic-workspace-id` request header. For this SDK’s per-request option, see [Select a workspace](https://platform.claude.com/docs/en/manage-claude/api-keys#select-a-workspace) on the Developer API keys page.

## Client configuration

Configure the client using environment variables:

```csharp
using Anthropic;

// Configured using the ANTHROPIC_API_KEY, ANTHROPIC_AUTH_TOKEN, and ANTHROPIC_BASE_URL environment variables
AnthropicClient client = new();
```

Or set the options in code:

```csharp
using Anthropic;

AnthropicClient client = new() { ApiKey = "my-anthropic-api-key" };
```

You can also combine the two approaches.
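As a minimal sketch of a combined setup, this client leaves the credential to the environment and sets only the base URL in code. It assumes `ANTHROPIC_API_KEY` is already set, and `https://example.com` is a placeholder:

```csharp
using Anthropic;

// Assumption: ANTHROPIC_API_KEY is set, so ApiKey is not assigned here.
// "https://example.com" is a placeholder base URL.
AnthropicClient client = new() { BaseUrl = "https://example.com" };
```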

The options in this table set the credential and the base URL. Other sections cover more options, such as [request timeouts](https://platform.claude.com/docs/en/cli-sdks-libraries/sdks/csharp#timeouts) and [retry settings](https://platform.claude.com/docs/en/cli-sdks-libraries/sdks/csharp#retries).

| Property | Environment variable | Default value |
| ----- | ----- | ----- |
| `ApiKey` | `ANTHROPIC_API_KEY` | None |
| `AuthToken` | `ANTHROPIC_AUTH_TOKEN` | None |
| `BaseUrl` | `ANTHROPIC_BASE_URL` | `"https://api.anthropic.com"` |

To call the API, the client needs a credential. Without one, the API returns a 401 error. The client can find one from a [CLI sign-in](https://platform.claude.com/docs/en/cli-sdks-libraries/cli/authentication) or [Workload Identity Federation](https://platform.claude.com/docs/en/manage-claude/workload-identity-federation), so you don’t have to set one with these options.

To pass a credential yourself, set `AuthToken` to an access token, such as one that federation issues, or set `ApiKey` to a [Developer API key](https://platform.claude.com/docs/en/manage-claude/api-keys). To learn which source takes priority when more than one is available, see the SDK’s [credential precedence](https://platform.claude.com/docs/en/manage-claude/wif-reference#credential-precedence).
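One way to pass an access token without hard-coding it is to read it at startup. This is a minimal sketch in which `MY_APP_ACCESS_TOKEN` is a hypothetical variable name, not one that the SDK reads:

```csharp
using System;
using Anthropic;

// MY_APP_ACCESS_TOKEN is a hypothetical name chosen for this example.
// Throwing here surfaces a missing token at startup instead of as a 401 later.
string token = Environment.GetEnvironmentVariable("MY_APP_ACCESS_TOKEN")
    ?? throw new InvalidOperationException("MY_APP_ACCESS_TOKEN is not set.");

AnthropicClient client = new() { AuthToken = token };
```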

### Modifying configuration

To temporarily use a modified client configuration while reusing the same connection and thread pools, call `WithOptions` on any client or service:

```csharp
using System;

var message = await client
    .WithOptions(options =>
        options with
        {
            BaseUrl = "https://example.com",
            Timeout = TimeSpan.FromSeconds(42),
        }
    )
    .Messages.Create(parameters);

Console.WriteLine(message);
```

You can use a [`with` expression](https://learn.microsoft.com/en-us/dotnet/csharp/language-reference/operators/with-expression) to construct the modified options.

The `WithOptions` method does not affect the original client or service.
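A `with` expression copies a value and changes only the listed properties on the copy. This minimal sketch shows that behavior on an anonymous type (C# 10 or later), which is a hypothetical stand-in for the SDK’s options type:

```csharp
using System;

// Hypothetical stand-in for the SDK's options type.
var original = new
{
    BaseUrl = "https://api.anthropic.com",
    Timeout = TimeSpan.FromMinutes(10),
};

// Copies `original`, then overrides Timeout on the copy only.
var modified = original with { Timeout = TimeSpan.FromSeconds(42) };

Console.WriteLine(original.Timeout); // 00:10:00
Console.WriteLine(modified.Timeout); // 00:00:42
Console.WriteLine(modified.BaseUrl); // https://api.anthropic.com
```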

## Streaming

Some SDK methods return the response as a stream of “chunks,” so you can process each chunk as soon as it arrives instead of waiting for the full response. Streaming methods generally correspond to [SSE](https://developer.mozilla.org/en-US/docs/Web/API/Server-sent_events) or [JSONL](https://jsonlines.org) responses.

A streaming method always has a `Streaming` suffix in its name, even if it doesn’t have a non-streaming variant.

These streaming methods return [`IAsyncEnumerable`](https://learn.microsoft.com/en-us/dotnet/api/system.collections.generic.iasyncenumerable-1):

```csharp
using System;
using Anthropic;
using Anthropic.Models.Messages;

AnthropicClient client = new();

MessageCreateParams parameters = new()
{
    MaxTokens = 1024,
    Messages = [new UserMessageParam { Content = "Hello, Claude" }],
    Model = Model.ClaudeOpus5_6,
};

await foreach (var message in client.Messages.CreateStreaming(parameters))
{
    Console.WriteLine(message);
}
```
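A common pattern is to show each chunk right away and also keep the full result. This minimal sketch uses `FakeChunks`, a hypothetical stand-in that yields plain strings, so it runs without calling the API:

```csharp
using System;
using System.Collections.Generic;
using System.Text;
using System.Threading.Tasks;

// Hypothetical stand-in for a streaming method.
static async IAsyncEnumerable<string> FakeChunks()
{
    foreach (var piece in new[] { "Hello", ", ", "world" })
    {
        await Task.Delay(10); // Simulates the wait between chunks
        yield return piece;
    }
}

var fullText = new StringBuilder();
await foreach (var chunk in FakeChunks())
{
    Console.Write(chunk);   // Show the chunk as soon as it arrives
    fullText.Append(chunk); // Keep it for the complete result
}
Console.WriteLine();
```

The items from `CreateStreaming` are typed objects rather than strings, so you would extract the text from each item before you append it.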

## Error handling

The SDK throws `AnthropicApiException` when the API returns an error response and `AnthropicIOException` when the SDK can’t connect to the API. These and the SDK’s other exceptions extend `AnthropicException`. [SDK error types](https://platform.claude.com/docs/en/api/errors#sdk-error-types) lists the cases (including errors in a stream), and [Handle errors](https://platform.claude.com/docs/en/api/handle-errors) shows how to catch these exceptions.
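This minimal sketch separates API errors from connection errors. It assumes the exception types are in the `Anthropic.Exceptions` namespace, and `TrySend` is a hypothetical helper:

```csharp
using System;
using System.Threading.Tasks;
using Anthropic;
using Anthropic.Exceptions; // Assumption: namespace of the exception types
using Anthropic.Models.Messages;

// Hypothetical helper: sends a request and describes the outcome.
static async Task<string> TrySend(AnthropicClient anthropic, MessageCreateParams request)
{
    try
    {
        await anthropic.Messages.Create(request);
        return "OK";
    }
    catch (AnthropicApiException e)
    {
        return $"API error: {e.Message}"; // The API returned an error response
    }
    catch (AnthropicIOException e)
    {
        return $"Connection error: {e.Message}"; // The SDK couldn't connect
    }
    catch (AnthropicException e)
    {
        return $"Other SDK error: {e.Message}"; // Any other SDK exception
    }
}

AnthropicClient client = new();

MessageCreateParams parameters = new()
{
    MaxTokens = 1024,
    Messages = [new UserMessageParam { Content = "Hello, Claude" }],
    Model = Model.ClaudeOpus5_6,
};

Console.WriteLine(await TrySend(client, parameters));
```

The `AnthropicException` clause comes last because C# requires a `catch` for a derived type to come before a `catch` for its base type.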

## Retries

By default, the SDK retries certain errors up to two times (three attempts in all).

The SDK retries the following error types:

* Connection errors and timeouts
* 408 Request Timeout
* 409 Conflict
* 429 Too Many Requests
* 5xx server errors

If a response has an `x-should-retry` header (`true` or `false`), the SDK follows it instead of the status. Between attempts, the SDK waits as long as the `retry-after` header says, or it uses a short exponential backoff.
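The rule for which responses are retried can be sketched as a small function. This illustrates the behavior described here and is not the SDK’s implementation:

```csharp
using System;

// Hypothetical helper: x-should-retry, when present, overrides the status code.
static bool ShouldRetry(int status, string? shouldRetryHeader) => shouldRetryHeader switch
{
    "true" => true,
    "false" => false,
    _ => status is 408 or 409 or 429 or (>= 500 and <= 599),
};

Console.WriteLine(ShouldRetry(429, null));           // True
Console.WriteLine(ShouldRetry(400, null));           // False
Console.WriteLine(ShouldRetry(500, "false"));        // False
```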

To set a custom number of retries, configure the client using the `MaxRetries` property:

```csharp
using Anthropic;

AnthropicClient client = new() { MaxRetries = 3 };
```

Or configure a single method call using `WithOptions`:

```csharp
using System;

var message = await client
    .WithOptions(options =>
        options with { MaxRetries = 3 }
    )
    .Messages.Create(parameters);

Console.WriteLine(message);
```

## Timeouts

By default, non-streaming requests time out after 10 minutes. If `MaxTokens` is below 20,000, the default timeout is shorter, with a minimum of 30 seconds.

To set a custom timeout, configure the client using the `Timeout` option:

```csharp
using System;
using Anthropic;

AnthropicClient client = new() { Timeout = TimeSpan.FromSeconds(42) };
```

Or configure a single method call using `WithOptions`:

```csharp
using System;

var message = await client
    .WithOptions(options =>
        options with { Timeout = TimeSpan.FromSeconds(42) }
    )
    .Messages.Create(parameters);

Console.WriteLine(message);
```

By default, a stream that has started fails after 5 minutes with no data. To change that limit, set `StreamIdleTimeout` on the client or in `WithOptions` (`Timeout.InfiniteTimeSpan` for no limit).
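As a minimal sketch, assuming `StreamIdleTimeout` accepts a `TimeSpan`, the following clients raise and remove the limit. The 10-minute value is only an example:

```csharp
using System;
using System.Threading;
using Anthropic;

// Assumption: StreamIdleTimeout accepts a TimeSpan. 10 minutes is an example value.
AnthropicClient longIdleClient = new() { StreamIdleTimeout = TimeSpan.FromMinutes(10) };

// No idle limit. Timeout here is System.Threading.Timeout.
AnthropicClient noIdleLimitClient = new() { StreamIdleTimeout = Timeout.InfiniteTimeSpan };
```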

## Pagination

Some SDK methods return paginated lists of results. You can read the results one page at a time or item by item across all pages.

### Auto-pagination

To iterate through all results across all pages, use the `Paginate` method, which automatically fetches more pages as needed. The method returns an [`IAsyncEnumerable`](https://learn.microsoft.com/en-us/dotnet/api/system.collections.generic.iasyncenumerable-1):

```csharp
using System;

var page = await client.Messages.Batches.List(parameters);
await foreach (var item in page.Paginate())
{
    Console.WriteLine(item);
}
```

### Manual pagination

To access the items on a page and request the next page yourself, use the `Items` property and the `HasNext` and `Next` methods:

```csharp
using System;

var page = await client.Messages.Batches.List();
while (true)
{
    foreach (var item in page.Items)
    {
        Console.WriteLine(item);
    }
    if (!page.HasNext())
    {
        break;
    }
    page = await page.Next();
}
```

## Response validation

In rare cases, the API might return a response that doesn’t match the expected type. By default, the SDK does not throw an exception in this case. It throws `AnthropicInvalidDataException` only if you directly access the property.
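This deferred check is similar to how `JsonDocument` in `System.Text.Json` behaves. The following sketch is only an analogy, not the SDK’s code, and the `count` field is made up. Parsing succeeds, and the type mismatch appears only when the value is read:

```csharp
using System;
using System.Text.Json;

// Hypothetical payload: `count` should be a number but arrives as a string.
// Parsing succeeds because the JSON is well-formed.
using var document = JsonDocument.Parse("{\"count\": \"not a number\"}");

var failedOnAccess = false;
try
{
    Console.WriteLine(document.RootElement.GetProperty("count").GetInt32());
}
catch (InvalidOperationException)
{
    failedOnAccess = true; // The mismatch surfaces only at this read
}

Console.WriteLine(failedOnAccess); // True
```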

To check up front that the whole response is well-typed, call `Validate`:

```csharp
var message = await client.Messages.Create(parameters);
message.Validate();
```

Or configure the client using the `ResponseValidation` option:

```csharp
using Anthropic;

AnthropicClient client = new() { ResponseValidation = true };
```

Or configure a single method call using `WithOptions`:

```csharp
using System;

var message = await client
    .WithOptions(options =>
        options with { ResponseValidation = true }
    )
    .Messages.Create(parameters);

Console.WriteLine(message);
```

## IChatClient integration

The SDK implements the `IChatClient` interface from the `Microsoft.Extensions.AI.Abstractions` library, so you can use `AnthropicClient` (and `Anthropic.Services.IBetaService`) with other libraries built on those abstractions. For example, you can pass tools from the MCP C# SDK (`ModelContextProtocol`) directly to an `AnthropicClient` exposed through `IChatClient`.

```csharp
using System;
using Anthropic;
using Microsoft.Extensions.AI;
using ModelContextProtocol.Client;

// Configured using the ANTHROPIC_API_KEY, ANTHROPIC_AUTH_TOKEN, and ANTHROPIC_BASE_URL environment variables
AnthropicClient client = new();

IChatClient chatClient = client.AsIChatClient("claude-opus-5-6")
    .AsBuilder()
    .UseFunctionInvocation()
    .Build();

// Using McpClient from the MCP C# SDK; `await using` disposes the client when done
await using McpClient learningServer = await McpClient.CreateAsync(
    new HttpClientTransport(new() { Endpoint = new("https://learn.microsoft.com/api/mcp") }));

ChatOptions options = new() { Tools = [.. await learningServer.ListToolsAsync()] };

Console.WriteLine(await chatClient.GetResponseAsync("Tell me about IChatClient", options));
```

## Requests and responses

To send a request to the Claude API, build an instance of a `Params` class and pass it to the corresponding client method. The SDK deserializes the response into an instance of a C# class.

For example, `client.Messages.Create` takes a `MessageCreateParams` and returns a `Task<Message>`.

## Advanced usage

### Binary responses

Some SDK methods return binary responses. They cover API responses that shouldn’t necessarily be parsed, such as non-JSON data.

These methods return `HttpResponse`:

```csharp
using System;
using Anthropic;
using Anthropic.Models.Files;

AnthropicClient client = new();

FileDownloadParams parameters = new() { FileID = "file_id" };

using var response = await client.Files.Download(parameters);

Console.WriteLine(response);
```

To save the response content to a file or any other [`Stream`](https://learn.microsoft.com/en-us/dotnet/api/system.io.stream), use the [`CopyToAsync`](https://learn.microsoft.com/en-us/dotnet/api/system.io.stream.copytoasync) method:

```csharp
using System.IO;
using Anthropic;
using Anthropic.Models.Files;

AnthropicClient client = new();

FileDownloadParams parameters = new() { FileID = "file_011CNha8iCJcU1wXNR6q4V8w" };
var path = "/home/user/documents/report.pdf";

using var response = await client.Files.Download(parameters);
using var contentStream = await response.ReadAsStream();
using var fileStream = File.Open(path, FileMode.Create);
await contentStream.CopyToAsync(fileStream); // Or any other Stream
```

### Raw responses

The SDK’s methods deserialize responses into instances of C# classes. To access the response headers, status code, or raw response body, prefix any HTTP method call on a client or service with `WithRawResponse`:

```csharp
var response = await client.WithRawResponse.Messages.Create(parameters);
var statusCode = response.StatusCode;
var headers = response.Headers;
```

You can also access the underlying `HttpResponseMessage` through the `RawMessage` property.
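Because `HttpResponseMessage` is a standard .NET type, the usual header APIs apply. This minimal sketch reads one header from a hand-built response. `FirstHeaderValue` is a hypothetical helper, and the `request-id` value is made up:

```csharp
using System;
using System.Linq;
using System.Net;
using System.Net.Http;

// Hypothetical helper: returns the first value of a header, or null if it's absent.
static string? FirstHeaderValue(HttpResponseMessage raw, string name) =>
    raw.Headers.TryGetValues(name, out var values) ? values.FirstOrDefault() : null;

// Hand-built response with a made-up header value, so no API call is needed.
using var sample = new HttpResponseMessage(HttpStatusCode.OK);
sample.Headers.Add("request-id", "req_example");

Console.WriteLine(FirstHeaderValue(sample, "request-id")); // req_example
```

With a real response, you would pass `response.RawMessage` in place of `sample`.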

For non-streaming responses, you can deserialize the response into an instance of a C# class if needed:

```csharp
using System;
using Anthropic.Models.Messages;

var response = await client.WithRawResponse.Messages.Create(parameters);
Message deserialized = await response.Deserialize();
Console.WriteLine(deserialized);
```

For streaming responses, you can deserialize the response to an `IAsyncEnumerable` if needed:

```csharp
using System;

var response = await client.WithRawResponse.Messages.CreateStreaming(parameters);
await foreach (var item in response.Enumerate())
{
    Console.WriteLine(item);
}
```

### Logging

The SDK has no logging option. To log requests, write a middleware with `Handler.Create()` and set it in `Handlers` when you create the client. For an example, see the [Registering middleware](https://platform.claude.com/docs/en/cli-sdks-libraries/middleware#registering-middleware) section of the SDK middleware page.
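A logging middleware typically calls the next step and records the result. This minimal sketch shows only that logic. The function passed to `Handler.Create()` takes `request`, `next`, and `cancellationToken`:

```csharp
using System;
using System.Diagnostics;
using Anthropic;
using Anthropic.Core;

AnthropicClient client = new()
{
    Handlers =
    [
        Handler.Create(async (request, next, cancellationToken) =>
        {
            var stopwatch = Stopwatch.StartNew();
            var response = await next(request, cancellationToken);
            // Logs the method, URL, status, and duration, but no headers or bodies.
            Console.WriteLine($"{request.Method} {request.RequestUri} -> {(int)response.StatusCode} in {stopwatch.ElapsedMilliseconds} ms");
            return response;
        }),
    ],
};
```

Leaving headers out of the log keeps credentials from ending up in log files.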

### OpenTelemetry tracing

When your application adds the SDK’s sources to its OpenTelemetry tracer provider with `AddSource("com.anthropic.sdk.csharp*")`, the SDK emits a span for each request that it sends. To send the spans to your observability platform, see [Set up OpenTelemetry with the Anthropic SDK](https://platform.claude.com/docs/en/manage-claude/opentelemetry/sdk).
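As a minimal sketch, assuming your project references the `OpenTelemetry` and `OpenTelemetry.Exporter.Console` packages, this setup prints spans to the console. The console exporter is an example choice for local testing:

```csharp
using Anthropic;
using OpenTelemetry;
using OpenTelemetry.Trace;

// Assumption: the OpenTelemetry and OpenTelemetry.Exporter.Console packages are installed.
// Keep the provider alive for as long as you want to collect spans.
using var tracerProvider = Sdk.CreateTracerProviderBuilder()
    .AddSource("com.anthropic.sdk.csharp*")
    .AddConsoleExporter()
    .Build();

// Each request this client sends produces a span while the provider is alive.
AnthropicClient client = new();
```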

### Undocumented API functionality

The SDK is typed for the documented API, but it also supports working with parts of the API that are undocumented or not yet supported.

## Platform integrations

<Note>
  For detailed platform setup guides with code examples, see:

  * [Amazon Bedrock (`bedrock-mantle`)](https://platform.claude.com/docs/en/build-with-claude/claude-in-amazon-bedrock)
  * [Amazon Bedrock (`bedrock-runtime`)](https://platform.claude.com/docs/en/build-with-claude/claude-on-amazon-bedrock-legacy)
  * [Claude Platform on AWS](https://platform.claude.com/docs/en/build-with-claude/claude-platform-on-aws)
  * [Claude Models on Google Cloud (Google managed)](https://platform.claude.com/docs/en/build-with-claude/claude-models-on-google-cloud/google-managed)
  * [Microsoft Foundry](https://platform.claude.com/docs/en/build-with-claude/claude-in-microsoft-foundry)

  See also [Claude Models on Google Cloud (Anthropic managed)](https://platform.claude.com/docs/en/build-with-claude/claude-models-on-google-cloud/anthropic-managed).
</Note>

The C# SDK supports the following platforms through separate NuGet packages:

* **Claude Models on Google Cloud (Google managed):** `Anthropic.Vertex`. See [Claude Models on Google Cloud (Google managed)](https://platform.claude.com/docs/en/build-with-claude/claude-models-on-google-cloud/google-managed) for client setup.

* **Bedrock:** `Anthropic.Bedrock`. Which client you use depends on the endpoint:

  * **`bedrock-mantle`:** `AnthropicBedrockMantleClient`. It takes an optional `MantleAwsClientOptions` config object.
  * **`bedrock-runtime`:** `AnthropicBedrockClient`, for the `InvokeModel` API. It accepts `AnthropicBedrockCredentialsHelper.FromEnv()` or explicit credentials.

* **Claude Platform on AWS:** `Anthropic.Aws`. Use `AnthropicAwsClient`; set `WorkspaceId` on the client or the `ANTHROPIC_AWS_WORKSPACE_ID` environment variable (see [Workspaces](https://platform.claude.com/docs/en/build-with-claude/claude-platform-on-aws#workspaces)). Available in beta.

* **Foundry:** `Anthropic.Foundry`. Use `AnthropicFoundryClient` with `DefaultAnthropicFoundryCredentials.FromEnv()` or explicit credentials.
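For example, this minimal sketch sets the workspace on the Claude Platform on AWS client. It assumes the namespace matches the package name and that the client has a parameterless constructor. The workspace ID is a placeholder:

```csharp
using Anthropic.Aws; // Assumption: the namespace matches the package name

// Assumption: parameterless constructor. "my-workspace-id" is a placeholder.
// Alternatively, omit WorkspaceId and set ANTHROPIC_AWS_WORKSPACE_ID.
AnthropicAwsClient client = new() { WorkspaceId = "my-workspace-id" };
```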

The C# SDK also supports Claude Models on Google Cloud (Anthropic managed) through `AnthropicGoogleCloudClient`, from the `Anthropic.GoogleCloud` package. This client is in beta. Set `WorkspaceId` on an optional `GoogleCloudClientOptions` value, or set the `ANTHROPIC_GOOGLE_CLOUD_WORKSPACE_ID` environment variable. See [Project, location, and workspace resolution](https://platform.claude.com/docs/en/build-with-claude/claude-models-on-google-cloud/anthropic-managed#project-location-and-workspace-resolution).

## Semantic versioning

This package generally follows [SemVer](https://semver.org/spec/v2.0.0.html) conventions, though certain backward-incompatible changes may be released as minor versions:

1. Changes to library internals that are technically public but not intended or documented for external use.
2. Changes that aren’t expected to impact the vast majority of users in practice.

The SDK treats backward compatibility as a priority so that you can rely on smooth upgrades.

Every request to the Claude API uses an API version. With this SDK, your requests use the API version that was current when your SDK’s major version was released, so you move to a new API version by upgrading to a new major version. Version 13.0.0 is the first to use `2026-10-21`. See [Migrating to API version 2026-10-21](https://platform.claude.com/docs/en/api/migration-2026-10-21#upgrade) for how to upgrade.

## Additional resources

* [GitHub repository](https://github.com/anthropics/anthropic-sdk-csharp)
* [NuGet package](https://www.nuget.org/packages/Anthropic)
* [C# API Reference](https://platform.claude.com/docs/en/api/csharp)
* [Streaming Messages](https://platform.claude.com/docs/en/build-with-claude/streaming)