---
title: Go SDK
url: https://platform.claude.com/docs/en/cli-sdks-libraries/sdks/go
description: Install and configure the Anthropic Go SDK with context-based cancellation and functional options
---

The Anthropic Go library provides convenient access to the Claude API from applications written in Go.

<Info>
  This page covers what’s specific to the Go SDK. To use Claude’s features, such as tools and structured outputs, see the guides in the [Features overview](https://platform.claude.com/docs/en/build-with-claude/overview). For every API method and parameter, see the [Go API Reference](https://platform.claude.com/docs/en/api/go).
</Info>

## Installation

```go
import (
	"github.com/anthropics/anthropic-sdk-go/v2" // imported as anthropic
)
```

Install with `go get`:

```bash
go get github.com/anthropics/anthropic-sdk-go/v2
```

## Requirements

This library requires Go 1.25+.

## Usage

```go
package main

import (
	"context"
	"fmt"

	"github.com/anthropics/anthropic-sdk-go/v2"
	"github.com/anthropics/anthropic-sdk-go/v2/option"
)

func main() {
	client := anthropic.NewClient(
		option.WithAPIKey("my-anthropic-api-key"), // defaults to os.LookupEnv("ANTHROPIC_API_KEY")
	)
	message, err := client.Messages.New(context.TODO(), anthropic.MessageNewParams{
		MaxTokens: 1024,
		Messages: []anthropic.MessageParam{
			anthropic.NewUserMessage(anthropic.NewTextBlock("What is a quaternion?")),
		},
		Model: anthropic.ModelClaudeOpus5_6,
	})
	if err != nil {
		panic(err.Error())
	}
	for _, block := range message.Content {
		if textBlock, ok := block.AsAny().(anthropic.TextBlock); ok {
			fmt.Println(textBlock.Text)
		}
	}
}
```

For authentication options, including Workload Identity Federation, see [Authentication](https://platform.claude.com/docs/en/manage-claude/authentication). If your API key is a [personal or service account key](https://platform.claude.com/docs/en/manage-claude/api-keys#key-types) scoped to the organization, set the workspace ID in the `anthropic-workspace-id` request header. For this SDK’s per-request option, see [Select a workspace](https://platform.claude.com/docs/en/manage-claude/api-keys#select-a-workspace) on the Developer API keys page.

<AccordionGroup>
  <Accordion title="Conversations">
    ```go
    messages := []anthropic.MessageParam{
    	anthropic.NewUserMessage(anthropic.NewTextBlock("What is my first name?")),
    }

    message, err := client.Messages.New(context.TODO(), anthropic.MessageNewParams{
    	Model:     anthropic.ModelClaudeOpus5_6,
    	Messages:  messages,
    	MaxTokens: 1024,
    })
    if err != nil {
    	panic(err)
    }

    fmt.Printf("%+v\n", message.Content)

    messages = append(messages, message.ToParam())
    messages = append(messages, anthropic.NewUserMessage(
    	anthropic.NewTextBlock("My full name is John Doe"),
    ))

    message, err = client.Messages.New(context.TODO(), anthropic.MessageNewParams{
    	Model:     anthropic.ModelClaudeOpus5_6,
    	Messages:  messages,
    	MaxTokens: 1024,
    })
    if err != nil {
    	panic(err)
    }

    fmt.Printf("%+v\n", message.Content)
    ```
  </Accordion>

  <Accordion title="System prompts">
    ```go
    message, err := client.Messages.New(context.TODO(), anthropic.MessageNewParams{
    	Model:     anthropic.ModelClaudeOpus5_6,
    	MaxTokens: 1024,
    	System: []anthropic.TextBlockParam{
    		{Text: "Be very serious at all times."},
    	},
    	Messages: messages,
    })
    if err != nil {
    	panic(err)
    }
    fmt.Printf("%+v\n", message.Content)
    ```
  </Accordion>

  <Accordion title="Streaming">
    ```go
    content := "What is a quaternion?"

    stream := client.Messages.NewStreaming(context.TODO(), anthropic.MessageNewParams{
    	Model:     anthropic.ModelClaudeOpus5_6,
    	MaxTokens: 1024,
    	Messages: []anthropic.MessageParam{
    		anthropic.NewUserMessage(anthropic.NewTextBlock(content)),
    	},
    })

    message := anthropic.Message{}
    for stream.Next() {
    	event := stream.Current()
    	err := message.Accumulate(event)
    	if err != nil {
    		panic(err)
    	}

    	switch eventVariant := event.AsAny().(type) {
    	case anthropic.ContentBlockDeltaEvent:
    		switch deltaVariant := eventVariant.Delta.AsAny().(type) {
    		case anthropic.TextDelta:
    			print(deltaVariant.Text)
    		}

    	}
    }

    if stream.Err() != nil {
    	panic(stream.Err())
    }
    ```
  </Accordion>

  <Accordion title="Tool calling">
    ```go
    package main

    import (
    	"context"
    	"encoding/json"
    	"fmt"

    	"github.com/anthropics/anthropic-sdk-go/v2"
    	"github.com/invopop/jsonschema"
    )

    func main() {
    	client := anthropic.NewClient()

    	content := "Where is San Francisco?"

    	println("[user]: " + content)

    	messages := []anthropic.MessageParam{
    		anthropic.NewUserMessage(anthropic.NewTextBlock(content)),
    	}

    	toolParams := []anthropic.ToolParam{
    		{
    			Name:        "get_coordinates",
    			Description: anthropic.String("Accepts a place as an address, then returns the latitude and longitude coordinates."),
    			InputSchema: GetCoordinatesInputSchema,
    		},
    	}
    	tools := make([]anthropic.ToolUnionParam, len(toolParams))
    	for i, toolParam := range toolParams {
    		tools[i] = anthropic.ToolUnionParam{OfTool: &toolParam}
    	}

    	for {
    		message, err := client.Messages.New(context.TODO(), anthropic.MessageNewParams{
    			Model:     anthropic.ModelClaudeOpus5_6,
    			MaxTokens: 1024,
    			Messages:  messages,
    			Tools:     tools,
    		})

    		if err != nil {
    			panic(err)
    		}

    		print(color("[assistant]: "))
    		for _, block := range message.Content {
    			switch block := block.AsAny().(type) {
    			case anthropic.TextBlock:
    				println(block.Text)
    				println()
    			case anthropic.ToolUseBlock:
    				inputJSON, _ := json.Marshal(block.Input)
    				println(block.Name + ": " + string(inputJSON))
    				println()
    			}
    		}

    		messages = append(messages, message.ToParam())
    		toolResults := []anthropic.ContentBlockParamUnion{}

    		for _, block := range message.Content {
    			switch variant := block.AsAny().(type) {
    			case anthropic.ToolUseBlock:
    				print(color("[user (" + block.Name + ")]: "))

    				var response interface{}
    				switch block.Name {
    				case "get_coordinates":
    					var input struct {
    						Location string `json:"location"`
    					}

    					err := json.Unmarshal([]byte(variant.JSON.Input.Raw()), &input)
    					if err != nil {
    						panic(err)
    					}

    					response = GetCoordinates(input.Location)
    				}

    				b, err := json.Marshal(response)
    				if err != nil {
    					panic(err)
    				}

    				println(string(b))

    				toolResults = append(toolResults, anthropic.NewToolResultBlock(block.ID, string(b), false))
    			}

    		}
    		if len(toolResults) == 0 {
    			break
    		}
    		messages = append(messages, anthropic.NewUserMessage(toolResults...))
    	}
    }

    type GetCoordinatesInput struct {
    	Location string `json:"location" jsonschema_description:"The location to look up."`
    }

    var GetCoordinatesInputSchema = GenerateSchema[GetCoordinatesInput]()

    type GetCoordinateResponse struct {
    	Long float64 `json:"long"`
    	Lat  float64 `json:"lat"`
    }

    func GetCoordinates(location string) GetCoordinateResponse {
    	return GetCoordinateResponse{
    		Long: -122.4194,
    		Lat:  37.7749,
    	}
    }

    func GenerateSchema[T any]() anthropic.ToolInputSchemaParam {
    	reflector := jsonschema.Reflector{
    		AllowAdditionalProperties: false,
    		DoNotReference:            true,
    	}
    	var v T

    	schema := reflector.Reflect(v)

    	return anthropic.ToolInputSchemaParam{
    		Properties: schema.Properties,
    		Required:   schema.Required,
    	}
    }

    func color(s string) string {
    	return fmt.Sprintf("\033[1;%sm%s\033[0m", "33", s)
    }
    ```
  </Accordion>
</AccordionGroup>

## Request fields

For request fields, the library follows the [`omitzero`](https://tip.golang.org/doc/go1.24#encodingjsonpkgencodingjson) semantics that `encoding/json` introduced in Go 1.24.

Whether the SDK sends a zero value in the body or query depends on the field:

| Field | Struct tag | Zero value |
| ----- | ----- | ----- |
| Required primitive, such as `int64` or `string`, or required `time.Time` | `api:"required"` without `omitzero` | Sent |
| `param.Opt[T]`, the type of most optional primitives | `omitzero` | Sent only if you set it, as in `anthropic.Int(0)` |
| Map, slice, string enum (such as `Model`), or struct other than `time.Time` | `omitzero` | Left out, even when required |

The SDK doesn’t check that you set required body or query fields, so it sends an unset `MaxTokens` as `0`. The API can accept that value and [return no output](https://platform.claude.com/docs/en/build-with-claude/prompt-caching#pre-warming-the-cache). To set a `param.Opt[T]` field, use a constructor, such as `anthropic.String(string)` or `anthropic.Int(int64)`.
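
The following minimal sketch reproduces the three rows of the table with only the standard library, assuming Go 1.24 or later for `omitzero`. The `opt`, `some`, `demoParams`, and `encode` names and the `count` key are hypothetical stand-ins, not the SDK's implementation of `param.Opt[T]`.

```go
package main

import (
	"encoding/json"
	"fmt"
)

// opt is a hypothetical stand-in for param.Opt[T], not the SDK's type.
type opt[T any] struct {
	value T
	set   bool
}

// IsZero tells omitzero (Go 1.24+) to drop the field if it was never set.
func (o opt[T]) IsZero() bool { return !o.set }

// MarshalJSON writes only the wrapped value.
func (o opt[T]) MarshalJSON() ([]byte, error) { return json.Marshal(o.value) }

// some plays the role of a constructor such as anthropic.Int (hypothetical).
func some[T any](v T) opt[T] { return opt[T]{value: v, set: true} }

// demoParams is a hypothetical struct with one field per table row.
type demoParams struct {
	MaxTokens int64      `json:"max_tokens"`     // required primitive: always sent
	Count     opt[int64] `json:"count,omitzero"` // optional: sent only if set
	Model     string     `json:"model,omitzero"` // enum-like string: dropped if empty
}

func encode(p demoParams) string {
	b, err := json.Marshal(p)
	if err != nil {
		panic(err)
	}
	return string(b)
}

func main() {
	fmt.Println(encode(demoParams{}))                      // {"max_tokens":0}
	fmt.Println(encode(demoParams{Count: some[int64](0)})) // {"max_tokens":0,"count":0}
}
```

The `set` flag is what separates an explicit `0` from a field you never touched. A plain `int64` can't carry that distinction.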

To check whether an `omitzero` field will be left out of the request, call `param.IsOmitted(any)`.

```go
p := anthropic.ExampleParams{
	ID:   "id_xxx",                // required property
	Name: anthropic.String("..."), // optional property

	Point: anthropic.Point{
		X: 0,                // required field will serialize as 0
		Y: anthropic.Int(1), // optional field will serialize as 1
		// ... omitted non-required fields will not be serialized
	},

	Origin: anthropic.Origin{}, // the zero value of [Origin] is considered omitted
}
```

To send `null` instead of a `param.Opt[T]`, use `param.Null[T]()`. To send `null` instead of a struct `T`, use `param.NullStruct[T]()`.

```go
p.Name = param.Null[string]()       // 'null' instead of string
p.Point = param.NullStruct[Point]() // 'null' instead of struct

param.IsNull(p.Name)  // true
param.IsNull(p.Point) // true
```

Request structs contain a `.SetExtraFields(map[string]any)` method that can send non-conforming fields in the request body. Extra fields overwrite any struct fields with a matching key.

<Warning>
  For security reasons, only use `SetExtraFields` with trusted data.
</Warning>

To send a custom value instead of a struct, use the generic function `param.Override` (for example, `param.Override[anthropic.FooParams](12)`).

```go
// In cases where the API specifies a given type,
// but you want to send something else, use [SetExtraFields]:
p.SetExtraFields(map[string]any{
	"x": 0.01, // send "x" as a float instead of int
})

// Send a number instead of an object
custom := param.Override[anthropic.FooParams](12)
```
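
The overwrite rule for extra fields can be sketched with the standard library. This is a rough model; `point` and `marshalWithExtras` are hypothetical names, not SDK code.

```go
package main

import (
	"encoding/json"
	"fmt"
)

// point is a hypothetical request struct.
type point struct {
	X int `json:"x"`
	Y int `json:"y"`
}

// marshalWithExtras is a hypothetical helper. It encodes v as a JSON object,
// then lets each extra key replace any struct field with the same key.
func marshalWithExtras(v any, extras map[string]any) (string, error) {
	base, err := json.Marshal(v)
	if err != nil {
		return "", err
	}
	merged := map[string]json.RawMessage{}
	if err := json.Unmarshal(base, &merged); err != nil {
		return "", err
	}
	for key, value := range extras {
		raw, err := json.Marshal(value)
		if err != nil {
			return "", err
		}
		merged[key] = raw // a matching key overwrites the typed field
	}
	out, err := json.Marshal(merged)
	return string(out), err
}

func main() {
	out, err := marshalWithExtras(point{X: 1, Y: 2}, map[string]any{"x": 0.01})
	if err != nil {
		panic(err)
	}
	fmt.Println(out) // {"x":0.01,"y":2}
}
```

Because any key can replace a typed field, whoever controls the extras map controls the request body. The map should hold only trusted data.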

### Request unions

A union is represented as a struct with one field per variant, each prefixed with `Of`. Only one field can be non-zero, and that field is the one serialized.

Subproperties of the union can be accessed through methods on the union struct. These methods return a pointer to the value, if present.

```go
// Only one field can be non-zero. Use param.IsOmitted() to check whether a field is unset.
type AnimalUnionParam struct {
	OfCat *Cat `json:",omitzero,inline"`
	OfDog *Dog `json:",omitzero,inline"`
}

animal := AnimalUnionParam{
	OfCat: &Cat{
		Name: "Whiskers",
		Owner: PersonParam{
			Address: AddressParam{Street: "3333 Coyote Hill Rd", ZipCode: 0},
		},
	},
}

// Mutating a field
if address := animal.GetOwner().GetAddress(); address != nil {
	address.ZipCode = 94304
}
```
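
One way to picture the serialization rule is a custom `MarshalJSON` that writes only the variant you set, with no `Of` wrapper key. All types in this sketch are hypothetical.

```go
package main

import (
	"encoding/json"
	"fmt"
)

// cat, dog, and animalUnion are hypothetical types.
type cat struct {
	Name string `json:"name"`
}

type dog struct {
	Breed string `json:"breed"`
}

type animalUnion struct {
	OfCat *cat
	OfDog *dog
}

// MarshalJSON writes the set variant inline.
func (u animalUnion) MarshalJSON() ([]byte, error) {
	// Only one field can be non-zero.
	if u.OfCat != nil {
		return json.Marshal(u.OfCat)
	}
	return json.Marshal(u.OfDog)
}

func encodeAnimal(u animalUnion) (string, error) {
	b, err := json.Marshal(u)
	return string(b), err
}

func main() {
	out, err := encodeAnimal(animalUnion{OfCat: &cat{Name: "Whiskers"}})
	if err != nil {
		panic(err)
	}
	fmt.Println(out) // {"name":"Whiskers"}
}
```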

### Deserializing parameters

<Note>
  `param.SetJSON` requires SDK v1.20.0 or later.
</Note>

Parameter types (types with `Param` in their names, such as `MessageNewParams` or `ToolUnionParam`) are designed for outgoing requests only. They marshal correctly to JSON but do not fully support round-trip deserialization. If you unmarshal JSON into a parameter struct and marshal it again, the SDK can lose values without an error. These include keys that the struct doesn’t define, unknown variants of most unions, and explicit nulls on fields that aren’t a `param.Opt[T]`.
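
Plain `encoding/json` shows the same kind of silent loss. In this sketch, `storedParams`, `roundTrip`, and the `tags` and `new_key` keys are hypothetical, and `omitempty` stands in for the SDK's `omitzero` handling.

```go
package main

import (
	"encoding/json"
	"fmt"
)

// storedParams is a hypothetical parameter struct.
type storedParams struct {
	Model string   `json:"model"`
	Tags  []string `json:"tags,omitempty"` // stand-in for an omitzero slice
}

// roundTrip decodes raw into the struct and encodes it again.
func roundTrip(raw string) (string, error) {
	var p storedParams
	if err := json.Unmarshal([]byte(raw), &p); err != nil {
		return "", err
	}
	b, err := json.Marshal(p)
	return string(b), err
}

func main() {
	out, err := roundTrip(`{"model":"m","tags":null,"new_key":1}`)
	if err != nil {
		panic(err)
	}
	// The unknown key and the explicit null are both gone, with no error.
	fmt.Println(out) // {"model":"m"}
}
```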

To rebuild parameters from raw JSON (for example, from a database, middleware, or a previous request) without that loss, make two calls:

1. Call `UnmarshalJSON` to fill the struct’s fields so that your code can read them.
2. Call `param.SetJSON` to attach the raw JSON. For `MessageNewParams`, the SDK then sends that JSON in place of the struct’s body fields, even if you change one.

```go
package main

import (
	"encoding/json"
	"fmt"

	"github.com/anthropics/anthropic-sdk-go/v2"
	"github.com/anthropics/anthropic-sdk-go/v2/packages/param"
)

func main() {
	original := anthropic.MessageNewParams{
		Model:     anthropic.ModelClaudeOpus5_6,
		MaxTokens: 1024,
		Messages: []anthropic.MessageParam{
			anthropic.NewUserMessage(anthropic.NewTextBlock("hello")),
		},
		Tools: []anthropic.ToolUnionParam{{
			OfBashTool20250124: &anthropic.ToolBash20250124Param{
				Type: "bash_20250124",
				Name: "bash",
			},
		}},
	}
	// Serialize params (for example, for storage or forwarding)
	b, err := json.Marshal(original)
	if err != nil {
		panic(err)
	}

	// Later, reconstruct params from the stored JSON
	var params anthropic.MessageNewParams
	if err := params.UnmarshalJSON(b); err != nil {
		panic(err)
	}
	param.SetJSON(b, &params)

	// params now marshals to the stored JSON, not to its fields
	b2, _ := json.Marshal(params)
	fmt.Println(string(b) == string(b2)) // true
}
```

For this use case, `param.SetJSON` (available since v1.20.0) is preferred over the more general `param.Override[T](any)` because it doesn’t require spelling out the type parameter and makes the round-trip intent explicit.

To rebuild a value that is itself a union, such as a single `MessageParam` or `ToolUnionParam`, skip step 1. If `UnmarshalJSON` fills a variant, the SDK sends that variant instead of the raw JSON.

## Response objects

All fields in response structs are ordinary value types (not pointers or wrappers). Response structs also include a special `JSON` field containing metadata about each property.

```go
type Animal struct {
	Name   string `json:"name" api:"nullable"`
	Owners int    `json:"owners"`
	Age    int    `json:"age"`
	JSON   struct {
		Name        respjson.Field
		Owners      respjson.Field
		Age         respjson.Field
		ExtraFields map[string]respjson.Field
	} `json:"-"`
}
```

To handle optional data, call `.Valid()` on the property's entry in the `JSON` field. `.Valid()` returns true when the property is present, non-`null`, and unmarshaled successfully.

If `.Valid()` returns false, the corresponding struct field holds its zero value.

```go
raw := `{"owners": 1, "name": null}`

var res Animal
if err := json.Unmarshal([]byte(raw), &res); err != nil {
	panic(err)
}

// Accessing regular fields

res.Owners // 1
res.Name   // ""
res.Age    // 0

// Optional field checks

res.JSON.Owners.Valid() // true
res.JSON.Name.Valid()   // false
res.JSON.Age.Valid()    // false

// Raw JSON values

res.JSON.Owners.Raw()                  // "1"
res.JSON.Name.Raw() == "null"          // true
res.JSON.Name.Raw() == respjson.Null   // true
res.JSON.Age.Raw() == ""               // true
res.JSON.Age.Raw() == respjson.Omitted // true
```
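
The three conditions behind `.Valid()` can be modeled with the standard library. This sketch uses a hypothetical `lookup` helper and a made-up `color` key rather than `respjson.Field`, and it adds the case where a property is present but has the wrong type.

```go
package main

import (
	"encoding/json"
	"fmt"
)

// lookup is a hypothetical helper. It returns the raw JSON for key and
// whether the value was present, non-null, and decoded into dst.
func lookup(body []byte, key string, dst any) (raw string, valid bool) {
	var props map[string]json.RawMessage
	if err := json.Unmarshal(body, &props); err != nil {
		return "", false
	}
	msg, present := props[key]
	if !present {
		return "", false // omitted
	}
	raw = string(msg)
	if raw == "null" {
		return raw, false // explicit null
	}
	return raw, json.Unmarshal(msg, dst) == nil
}

func main() {
	body := []byte(`{"owners": 1, "name": null, "age": "old"}`)

	fmt.Println(lookup(body, "owners", new(int)))  // 1 true
	fmt.Println(lookup(body, "name", new(string))) // null false
	fmt.Println(lookup(body, "age", new(int)))     // "old" false

	raw, valid := lookup(body, "color", new(string))
	fmt.Println(raw == "", valid) // true false
}
```

The validity flag is false for three different reasons here, so the raw value is what tells them apart.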

These `.JSON` structs also include an `ExtraFields` map containing any properties in the JSON response that were not specified in the struct. This can be useful for API features not yet present in the SDK.

```go
body := res.JSON.ExtraFields["my_unexpected_field"].Raw()
```

### Response unions

In responses, a union is represented by a flattened struct that contains every field from each of its object variants. To convert it to a variant, use the `.AsFooVariant()` method, or the `.AsAny()` method if the union has one.

If a response union includes primitive variants, they appear as fields alongside the object properties, prefixed with `Of` and tagged `json:"...,inline"`.

```go
type AnimalUnion struct {
	// From variants [Dog], [Cat]
	Owner Person `json:"owner"`
	// From variant [Dog]
	DogBreed string `json:"dog_breed"`
	// From variant [Cat]
	CatBreed string `json:"cat_breed"`
	// ...

	JSON struct {
		Owner respjson.Field
		// ...
	} `json:"-"`
}

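// Read a field that the variants share, without converting the union
if animal.Owner.Address.ZipCode == "" {
	panic("missing zip code")
}

// Switch on the variant
switch variant := animal.AsAny().(type) {
case Dog:
	fmt.Printf("dog: %+v\n", variant)
case Cat:
	fmt.Printf("cat: %+v\n", variant)
default:
	panic("unexpected type")
}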
```
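
A runnable sketch of the flattened layout might look like this. It assumes a `type` key identifies the variant; that key and every type and function name here are hypothetical, not the SDK's implementation of `.AsAny()`.

```go
package main

import (
	"encoding/json"
	"fmt"
)

// dog, cat, and animalUnion are hypothetical types.
type dog struct{ DogBreed string }
type cat struct{ CatBreed string }

// animalUnion flattens the fields of both variants into one struct.
type animalUnion struct {
	Type     string `json:"type"` // assumption: a discriminator key
	DogBreed string `json:"dog_breed"`
	CatBreed string `json:"cat_breed"`
}

// asAny returns the concrete variant, or nil if Type is unknown.
func (u animalUnion) asAny() any {
	switch u.Type {
	case "dog":
		return dog{DogBreed: u.DogBreed}
	case "cat":
		return cat{CatBreed: u.CatBreed}
	}
	return nil
}

func describe(raw string) (string, error) {
	var u animalUnion
	if err := json.Unmarshal([]byte(raw), &u); err != nil {
		return "", err
	}
	switch v := u.asAny().(type) {
	case dog:
		return "dog: " + v.DogBreed, nil
	case cat:
		return "cat: " + v.CatBreed, nil
	default:
		return "", fmt.Errorf("unexpected type %q", u.Type)
	}
}

func main() {
	out, err := describe(`{"type":"cat","cat_breed":"siamese"}`)
	if err != nil {
		panic(err)
	}
	fmt.Println(out) // cat: siamese
}
```

Keeping a `default` case lets your code notice a variant it doesn't recognize instead of reading empty fields.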

## Error handling

When the API returns a non-success status code, the SDK returns an error of type `*anthropic.Error`. It contains the `StatusCode`, `*http.Request`, and `*http.Response` values of the request, along with the JSON of the error body (much like other response objects in the SDK). The error also includes the `RequestID` from the response headers, which is useful for troubleshooting with Anthropic support.

To handle errors, use the `errors.As` pattern:

```go
_, err := client.Messages.New(context.TODO(), anthropic.MessageNewParams{
	MaxTokens: 1024,
	Messages: []anthropic.MessageParam{
		anthropic.NewUserMessage(anthropic.NewTextBlock("What is a quaternion?")),
	},
	Model: anthropic.ModelClaudeOpus5_6,
})
if err != nil {
	var apierr *anthropic.Error
	if errors.As(err, &apierr) {
		println("Request ID:", apierr.RequestID)
		println(string(apierr.DumpRequest(true)))  // Prints the serialized HTTP request
		println(string(apierr.DumpResponse(true))) // Prints the serialized HTTP response
	}
	panic(err.Error()) // For an error status, the text includes the status code and any request ID
}
```

To branch on the error code and the HTTP status, see [Handle errors](https://platform.claude.com/docs/en/api/handle-errors).

Errors that don’t come from the API have other types. For example, if the SDK can’t connect, use `errors.As` to find a `*url.Error`, which might wrap a `*net.OpError`.
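
A minimal sketch of that check, using only standard library types. The `classify` and `sampleDialError` helpers and the category strings are hypothetical, and the sample error is built by hand so that the code runs without a network.

```go
package main

import (
	"errors"
	"fmt"
	"net"
	"net/url"
)

// classify is a hypothetical helper that labels transport-level errors.
func classify(err error) string {
	var urlErr *url.Error
	if !errors.As(err, &urlErr) {
		return "other" // not an HTTP transport error
	}
	if urlErr.Timeout() {
		return "timeout"
	}
	// errors.As walks the wrap chain, so it also finds a nested *net.OpError.
	var opErr *net.OpError
	if errors.As(err, &opErr) {
		return "network: " + opErr.Op
	}
	return "transport"
}

// sampleDialError builds a made-up error shaped like a failed connection.
func sampleDialError() error {
	return &url.Error{
		Op:  "Post",
		URL: "https://example.com",
		Err: &net.OpError{Op: "dial", Net: "tcp", Err: errors.New("connection refused")},
	}
}

func main() {
	fmt.Println(classify(sampleDialError())) // network: dial
}
```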

## Retries

By default, the SDK retries certain errors up to two times (three attempts in all). It retries [some create methods](https://platform.claude.com/docs/en/cli-sdks-libraries/sdks/go#retries-for-create-methods) in fewer cases.

For most methods, such as `client.Messages.New()`, the SDK retries connection errors, timeouts, 408 Request Timeout, 409 Conflict, 429 Too Many Requests, and 5xx server errors.

For these methods, if a response has an `x-should-retry` header (`true` or `false`), the SDK follows it instead of the status. Between attempts, the SDK waits as long as the `retry-after` header says, or it uses a short exponential backoff.
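
The rules for responses can be sketched as two small functions. This is a simplified model, not the SDK's code: the function names are hypothetical, the 500 ms base delay is an assumed value, and only the whole-seconds form of `retry-after` is handled.

```go
package main

import (
	"fmt"
	"net/http"
	"strconv"
	"time"
)

// baseDelay is an assumed value, not the SDK's setting.
const baseDelay = 500 * time.Millisecond

// shouldRetry (hypothetical) lets x-should-retry win over the status code.
func shouldRetry(status int, h http.Header) bool {
	switch h.Get("x-should-retry") {
	case "true":
		return true
	case "false":
		return false
	}
	return status == http.StatusRequestTimeout ||
		status == http.StatusConflict ||
		status == http.StatusTooManyRequests ||
		status >= 500
}

// retryDelay (hypothetical) uses retry-after in seconds if it parses,
// and otherwise doubles baseDelay for each zero-based attempt.
func retryDelay(attempt int, h http.Header) time.Duration {
	if secs, err := strconv.Atoi(h.Get("retry-after")); err == nil && secs >= 0 {
		return time.Duration(secs) * time.Second
	}
	return baseDelay << attempt
}

// header builds a header set with a single entry.
func header(key, value string) http.Header {
	h := http.Header{}
	h.Set(key, value)
	return h
}

func main() {
	fmt.Println(shouldRetry(429, nil))                               // true
	fmt.Println(shouldRetry(500, header("x-should-retry", "false"))) // false
	fmt.Println(retryDelay(0, header("retry-after", "3")))           // 3s
	fmt.Println(retryDelay(2, nil))                                  // 2s
}
```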

Use `option.WithMaxRetries()` to configure or disable retries:

```go
// Configure the default for all requests:
client := anthropic.NewClient(
	option.WithMaxRetries(0), // default is 2
)

// Override per-request:
// ...
client.Messages.New(
	context.TODO(),
	anthropic.MessageNewParams{
		MaxTokens: 1024,
		Messages: []anthropic.MessageParam{
			anthropic.NewUserMessage(anthropic.NewTextBlock("What is a quaternion?")),
		},
		Model: anthropic.ModelClaudeOpus5_6,
	},
	option.WithMaxRetries(5),
)
```

### Retries for create methods

To avoid duplicate resources, the SDK retries some create methods, such as `client.Beta.Agents.New()`, in only two cases:

* The API returns a 429 Too Many Requests response.
* The SDK can’t connect to the API, so it never sends the request.

In both cases, the API hasn’t processed the request, so a retry can’t create a second resource.

These methods return any other error without a retry even if the response has `x-should-retry: true`. The API might have created the resource if a server error occurred or if the connection dropped or timed out after the SDK sent the request. Check whether the resource exists before you call the method again.
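
One possible shape for that check is sketched here against a fake store that creates the resource but loses the response. Everything in it is hypothetical: `fakeStore` stands in for your create and list calls, `errAmbiguous` stands in for a server error or dropped connection, and looking up by name assumes that names are unique.

```go
package main

import (
	"errors"
	"fmt"
)

// errAmbiguous (hypothetical) means the resource may or may not exist.
var errAmbiguous = errors.New("connection dropped after the request was sent")

// fakeStore is a hypothetical stand-in for the API.
type fakeStore struct {
	ids         map[string]string
	createCalls int
}

func newFakeStore() *fakeStore { return &fakeStore{ids: map[string]string{}} }

// create stores the resource, then simulates a lost response.
func (s *fakeStore) create(name string) (string, error) {
	s.createCalls++
	s.ids[name] = fmt.Sprintf("id_%d", s.createCalls)
	return "", errAmbiguous
}

// find assumes names are unique.
func (s *fakeStore) find(name string) (string, bool) {
	id, ok := s.ids[name]
	return id, ok
}

// createOrFind calls create again only if the resource isn't found.
func createOrFind(s *fakeStore, name string) (string, error) {
	id, err := s.create(name)
	if !errors.Is(err, errAmbiguous) {
		return id, err // success, or an error with a known outcome
	}
	if existing, ok := s.find(name); ok {
		return existing, nil
	}
	return s.create(name)
}

func main() {
	store := newFakeStore()
	id, err := createOrFind(store, "demo")
	fmt.Println(id, err, store.createCalls) // id_1 <nil> 1
}
```

The lookup narrows the window for duplicates but might not close it, because a slow first request could still finish after the check.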

## Timeouts

By default, these limits apply to each attempt at a request:

* **Non-streaming Messages requests:** The attempt times out after 10 minutes.
* **All requests to the Claude API:** The default HTTP client waits at most 10 minutes for the response headers.

Neither limit caps the total length of a stream. To limit a whole call, pass a context that has a timeout.

If a request is [retried](https://platform.claude.com/docs/en/cli-sdks-libraries/sdks/go#retries), the context timeout does not start over. To set a timeout for each attempt, use `option.WithRequestTimeout()`.

```go
// This sets the timeout for the request, including all the retries.
ctx, cancel := context.WithTimeout(context.Background(), 5*time.Minute)
defer cancel()
// ...
client.Messages.New(
	ctx,
	anthropic.MessageNewParams{
		MaxTokens: 1024,
		Messages: []anthropic.MessageParam{
			anthropic.NewUserMessage(anthropic.NewTextBlock("What is a quaternion?")),
		},
		Model: anthropic.ModelClaudeOpus5_6,
	},
	// This sets the per-retry timeout
	option.WithRequestTimeout(20*time.Second),
)
```
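
To see how the two timeouts interact, this sketch derives a fresh per-attempt context from one overall context. The helper names and durations are hypothetical, there is no backoff between attempts, and the nesting is an assumed model of the behavior rather than the SDK's code.

```go
package main

import (
	"context"
	"fmt"
	"time"
)

// hang simulates a request that never responds.
func hang(ctx context.Context) error {
	<-ctx.Done()
	return ctx.Err()
}

// attemptsMade (hypothetical) returns how many of three attempts run
// under an overall timeout and a per-attempt timeout.
func attemptsMade(total, perAttempt time.Duration) int {
	const maxAttempts = 3
	ctx, cancel := context.WithTimeout(context.Background(), total)
	defer cancel()

	for i := 1; i <= maxAttempts; i++ {
		// The per-attempt clock starts over, but it can't outlive ctx.
		attemptCtx, cancelAttempt := context.WithTimeout(ctx, perAttempt)
		err := hang(attemptCtx)
		cancelAttempt()
		if err == nil || ctx.Err() != nil {
			return i // success, or the overall deadline has passed
		}
	}
	return maxAttempts
}

func main() {
	fmt.Println(attemptsMade(5*time.Second, 10*time.Millisecond)) // 3
	fmt.Println(attemptsMade(10*time.Millisecond, 5*time.Second)) // 1
}
```

If the context timeout is shorter than the per-attempt timeout, a single hung attempt uses the whole budget and leaves no time for a retry.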

By default, a stream that has started fails after 5 minutes with no data. To change that limit, pass `option.WithStreamIdleTimeout()` to the client or the request (`0` for no limit).
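
An idle timeout differs from a total timeout because its clock restarts whenever data arrives. This sketch models that with a channel; `consume`, `errIdle`, and the durations are hypothetical and don't reflect how the SDK implements the option.

```go
package main

import (
	"errors"
	"fmt"
	"time"
)

// errIdle is a hypothetical error for a stalled stream.
var errIdle = errors.New("stream idle timeout")

// consume (hypothetical) reads events until the channel closes or
// no event arrives within idle.
func consume(events <-chan string, idle time.Duration) ([]string, error) {
	var got []string
	for {
		select {
		case event, ok := <-events:
			if !ok {
				return got, nil // the stream ended normally
			}
			got = append(got, event)
		case <-time.After(idle): // a new timer starts on each loop pass
			return got, errIdle
		}
	}
}

func main() {
	stalled := make(chan string, 1)
	stalled <- "first" // one event, then silence
	got, err := consume(stalled, 20*time.Millisecond)
	fmt.Println(got, err) // [first] stream idle timeout
}
```

A stream that keeps sending data never trips this limit, however long it runs.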

## Long requests

<Warning>
  Consider using the streaming Messages API for longer-running requests.
</Warning>

Avoid setting a large `MaxTokens` value without streaming. Some networks drop idle connections after a period of time, which can cause the request to fail or [time out](https://platform.claude.com/docs/en/cli-sdks-libraries/sdks/go#timeouts) before it receives a response from Anthropic.

The SDK uses `MaxTokens` to estimate how long a non-streaming Messages request could take. If the estimate is over 10 minutes, the SDK doesn’t send the request. It returns the error `streaming is required for operations that may take longer than 10 minutes`. To avoid the error, do either of the following:

* **Stream the response (recommended):** Call `client.Messages.NewStreaming()`.
* **Set a request timeout:** Pass [`option.WithRequestTimeout()`](https://platform.claude.com/docs/en/cli-sdks-libraries/sdks/go#timeouts) directly to the client or the request. Any non-zero value prevents the error, so choose one that’s long enough for the response. A timeout on the context doesn’t prevent it. An idle connection can still drop.

If you set a timeout, the default HTTP client still waits at most 10 minutes for the response headers. To wait longer, also pass your own client, such as `&http.Client{}`, with `option.WithHTTPClient()`.
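
If you want a longer header wait that is still bounded, one option is to clone Go's default transport and set `ResponseHeaderTimeout`. In this sketch, the helper names and the 30-minute value are hypothetical, and the client might not match other settings of the SDK's default client.

```go
package main

import (
	"fmt"
	"net/http"
	"time"
)

// newLongWaitClient (hypothetical) waits up to headerWait for response headers.
func newLongWaitClient(headerWait time.Duration) *http.Client {
	// Clone so that the shared http.DefaultTransport isn't modified.
	transport := http.DefaultTransport.(*http.Transport).Clone()
	transport.ResponseHeaderTimeout = headerWait
	return &http.Client{Transport: transport}
}

// headerTimeout reads the configured wait back from the client.
func headerTimeout(c *http.Client) time.Duration {
	return c.Transport.(*http.Transport).ResponseHeaderTimeout
}

func main() {
	client := newLongWaitClient(30 * time.Minute) // assumed value
	fmt.Println(headerTimeout(client))            // 30m0s
}
```

Pass the result to `option.WithHTTPClient()` together with an `option.WithRequestTimeout()` value that covers the same wait.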

## File uploads

Request parameters that correspond to file uploads in multipart requests are typed as `io.Reader`. The SDK sends the reader’s contents as a multipart form part with these values:

* **File name:** Empty, unless the reader has a `Filename()` or `Name()` method. A file that `os.Open()` returns has `Name()`, and the SDK sends the part of its path after the last `/`.
* **Content type:** `application/octet-stream`, unless the reader has a `ContentType()` method.

To set both yourself, wrap the reader with the `anthropic.File()` helper, which takes the reader, a file name, and a content type:

```go
// A file from the filesystem
file, err := os.Open("/path/to/file.json")
if err != nil {
	panic(err)
}
defer file.Close()
fileMetadata, err := client.Files.Upload(context.TODO(), anthropic.FileUploadParams{
	File: anthropic.File(file, "custom-name.json", "application/json"),
})
if err != nil {
	panic(err)
}
fmt.Println(fileMetadata.ID)

// A file from a string
fileMetadata, err = client.Files.Upload(context.TODO(), anthropic.FileUploadParams{
	File: anthropic.File(strings.NewReader("my file contents"), "custom-name.json", "application/json"),
})
if err != nil {
	panic(err)
}
fmt.Println(fileMetadata.ID)
```
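
The file name and content type rules amount to optional-interface checks on the reader. This sketch models them with hypothetical `partMetadata` and `namedReader` names.

```go
package main

import (
	"fmt"
	"io"
	"os"
	"strings"
)

// partMetadata (hypothetical) picks the multipart file name and content type.
func partMetadata(r io.Reader) (name, contentType string) {
	if f, ok := r.(interface{ Filename() string }); ok {
		name = f.Filename()
	} else if n, ok := r.(interface{ Name() string }); ok {
		full := n.Name()
		name = full[strings.LastIndex(full, "/")+1:] // part after the last "/"
	}

	contentType = "application/octet-stream"
	if c, ok := r.(interface{ ContentType() string }); ok {
		contentType = c.ContentType()
	}
	return name, contentType
}

// namedReader (hypothetical) wraps a reader and supplies both values.
type namedReader struct {
	io.Reader
	name, mime string
}

func (r namedReader) Filename() string    { return r.name }
func (r namedReader) ContentType() string { return r.mime }

func main() {
	readers := []io.Reader{
		strings.NewReader("data"), // neither method
		os.Stdin,                  // an *os.File, which has Name()
		namedReader{strings.NewReader("{}"), "custom-name.json", "application/json"},
	}
	for _, r := range readers {
		name, contentType := partMetadata(r)
		fmt.Printf("%q %q\n", name, contentType)
	}
}
```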

## Pagination

This library provides two ways to work with paginated list endpoints.

Use the `.ListAutoPaging()` methods to iterate through items across all pages:

```go
iter := client.Messages.Batches.ListAutoPaging(context.TODO(), anthropic.MessageBatchListParams{
	Limit: anthropic.Int(20),
})
// Automatically fetches more pages as needed.
for iter.Next() {
	messageBatch := iter.Current()
	fmt.Println(messageBatch.ID)
}
if err := iter.Err(); err != nil {
	panic(err.Error())
}
```

Or use the `.List()` methods to fetch a single page as a standard response object with helper methods such as `.GetNextPage()`:

```go
page, err := client.Messages.Batches.List(context.TODO(), anthropic.MessageBatchListParams{
	Limit: anthropic.Int(20),
})
for page != nil {
	for _, batch := range page.Data {
		fmt.Println(batch.ID)
	}
	page, err = page.GetNextPage()
}
if err != nil {
	panic(err.Error())
}
```

## RequestOptions

This library uses the functional options pattern. Functions defined in the `option` package return a `RequestOption`, which is a closure that mutates a `RequestConfig`. You can pass these options to the client or to individual requests. For example:

```go
client := anthropic.NewClient(
	// Adds a header to every request made by the client
	option.WithHeader("X-Some-Header", "custom_header_info"),
)

client.Messages.New(context.TODO(), // ...,
	// Override the header
	option.WithHeader("X-Some-Header", "some_other_custom_header_info"),
	// Add an undocumented field to the request body, using sjson syntax
	option.WithJSONSet("some.json.path", map[string]string{"my": "object"}),
)
```
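
A minimal sketch of the pattern shows why the per-request header wins. The lowercase types and functions are hypothetical stand-ins for the SDK's, and the sketch assumes client options are applied before request options.

```go
package main

import "fmt"

// requestConfig, requestOption, and demoClient are hypothetical stand-ins.
type requestConfig struct {
	headers map[string]string
}

// requestOption is a closure that mutates a requestConfig.
type requestOption func(*requestConfig)

func withHeader(key, value string) requestOption {
	return func(c *requestConfig) { c.headers[key] = value }
}

type demoClient struct {
	opts []requestOption
}

// resolve builds a fresh config for one request.
// Assumption: client options run first, so request options override them.
func (c demoClient) resolve(perRequest ...requestOption) requestConfig {
	cfg := requestConfig{headers: map[string]string{}}
	for _, opt := range c.opts {
		opt(&cfg)
	}
	for _, opt := range perRequest {
		opt(&cfg)
	}
	return cfg
}

func main() {
	client := demoClient{opts: []requestOption{withHeader("X-Some-Header", "client")}}

	override := client.resolve(withHeader("X-Some-Header", "request"))
	fmt.Println(override.headers["X-Some-Header"])         // request
	fmt.Println(client.resolve().headers["X-Some-Header"]) // client
}
```

Each call builds its own config, so an override on one request doesn't carry over to the next.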

While debugging, pass `option.WithDebugLog(nil)` to log HTTP requests and responses.

See the [full list of request options](https://pkg.go.dev/github.com/anthropics/anthropic-sdk-go/v2/option).

## HTTP client customization

For request middleware (`option.WithMiddleware`) and replacing the default `http.Client` (`option.WithHTTPClient`), see [SDK middleware](https://platform.claude.com/docs/en/cli-sdks-libraries/middleware).

## Platform integrations

<Note>
  For detailed platform setup guides with code examples, see:

  * [Amazon Bedrock (`bedrock-mantle`)](https://platform.claude.com/docs/en/build-with-claude/claude-in-amazon-bedrock)
  * [Amazon Bedrock (`bedrock-runtime`)](https://platform.claude.com/docs/en/build-with-claude/claude-on-amazon-bedrock-legacy)
  * [Claude Platform on AWS](https://platform.claude.com/docs/en/build-with-claude/claude-platform-on-aws)
  * [Claude Models on Google Cloud (Google managed)](https://platform.claude.com/docs/en/build-with-claude/claude-models-on-google-cloud/google-managed)
  * [Microsoft Foundry](https://platform.claude.com/docs/en/build-with-claude/claude-in-microsoft-foundry)

  See also [Claude Models on Google Cloud (Anthropic managed)](https://platform.claude.com/docs/en/build-with-claude/claude-models-on-google-cloud/anthropic-managed).
</Note>

The Go SDK supports the following platforms:

* **Claude Models on Google Cloud (Google managed):** `import "github.com/anthropics/anthropic-sdk-go/v2/vertex"`. Use `vertex.WithGoogleAuth(ctx, region, projectID)` or `vertex.WithCredentials(ctx, region, projectID, creds)`.

* **Bedrock:** `import "github.com/anthropics/anthropic-sdk-go/v2/bedrock"`. What you use depends on the endpoint:

  * **`bedrock-mantle`:** `bedrock.NewMantleClient`. It streams over SSE.
  * **`bedrock-runtime`:** `bedrock.WithLoadDefaultConfig(ctx)` or `bedrock.WithConfig(cfg)`, for the `InvokeModel` API.

* **Claude Platform on AWS:** `import anthropicaws "github.com/anthropics/anthropic-sdk-go/v2/aws"`. Use `anthropicaws.NewClient(ctx, cfg)` with an `anthropicaws.ClientConfig` value to construct a client; set `WorkspaceID` on the config or the `ANTHROPIC_AWS_WORKSPACE_ID` environment variable. The `anthropicaws` import alias avoids a name collision with `github.com/aws/aws-sdk-go-v2/aws` when both are imported. Available in beta.

* **Foundry:** `import "github.com/anthropics/anthropic-sdk-go/v2/foundry"`. Use `foundry.NewClient(cfg)` with a `foundry.ClientConfig` value to construct a client; set `APIKey` (or `AzureADTokenProvider` for Microsoft Entra ID) and `Resource` on the config, or the `ANTHROPIC_FOUNDRY_API_KEY` and `ANTHROPIC_FOUNDRY_RESOURCE` environment variables.

The Go SDK also supports Claude Models on Google Cloud (Anthropic managed) through the `github.com/anthropics/anthropic-sdk-go/v2/googlecloud` package. To construct a client, call `googlecloud.NewClient(ctx, cfg)` with a `googlecloud.ClientConfig` value. This client is in beta. Set `WorkspaceID` on the config or set the `ANTHROPIC_GOOGLE_CLOUD_WORKSPACE_ID` environment variable. See [Project, location, and workspace resolution](https://platform.claude.com/docs/en/build-with-claude/claude-models-on-google-cloud/anthropic-managed#project-location-and-workspace-resolution) for how the client resolves the workspace ID.

## Advanced usage

### Accessing raw response data (for example, response headers)

To access the raw HTTP response, use the `option.WithResponseInto()` request option. This is useful when you need to examine response headers, status codes, or other details.

```go
// Create a variable to store the HTTP response
var response *http.Response
message, err := client.Messages.New(
	context.TODO(),
	anthropic.MessageNewParams{
		MaxTokens: 1024,
		Messages: []anthropic.MessageParam{
			anthropic.NewUserMessage(anthropic.NewTextBlock("What is a quaternion?")),
		},
		Model: anthropic.ModelClaudeOpus5_6,
	},
	option.WithResponseInto(&response),
)
if err != nil {
	panic(err) // stop here so the code doesn't read message or response after a failure
}
fmt.Printf("%+v\n", message.Content)

fmt.Printf("Status Code: %d\n", response.StatusCode)
fmt.Printf("Headers: %+#v\n", response.Header)
```

### OpenTelemetry tracing

When your application registers an OpenTelemetry tracer provider, the SDK emits a span for each request that it sends. To send the spans to your observability platform, see [Set up OpenTelemetry with the Anthropic SDK](https://platform.claude.com/docs/en/manage-claude/opentelemetry/sdk).

### Making custom/undocumented requests

This library is typed for convenient access to the documented API. You can still use it to access undocumented endpoints, parameters, or response properties.

#### Undocumented endpoints

To make requests to undocumented endpoints, use `client.Get`, `client.Post`, or the method for another HTTP verb. These requests respect the `RequestOptions` set on the client, such as retries.

```go
var (
	// params can be an io.Reader, a []byte, an encoding/json serializable object,
	// or a "...Params" struct defined in this library.
	params map[string]any

	// result can be a []byte, an *http.Response, an encoding/json deserializable object,
	// or a model defined in this library.
	result *http.Response
)
err := client.Post(context.Background(), "/unspecified", params, &result)
if err != nil {
	// ...
}
```

#### Undocumented request parameters

To send an undocumented parameter, use `option.WithQuery()` for the query string or `option.WithJSONSet()` for a JSON body. For the body, you can also call `SetExtraFields` on the params struct (see [Request fields](https://platform.claude.com/docs/en/cli-sdks-libraries/sdks/go#request-fields)). This example, which uses made-up `Foo` types, sets a nested body field with an [sjson path](https://github.com/tidwall/sjson):

```go
params := FooNewParams{
	ID: "id_xxxx",
	Data: FooNewParamsData{
		FirstName: anthropic.String("John"),
	},
}
client.Foo.New(context.Background(), params, option.WithJSONSet("data.last_name", "Doe"))
```
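
To show what a dotted path such as `data.last_name` does to the body, this sketch sets a nested key with the standard library. The `setPath` helper is hypothetical and covers only plain object keys, a small subset of sjson syntax. The `id` and `first_name` JSON keys are assumed names for the made-up `Foo` fields.

```go
package main

import (
	"encoding/json"
	"fmt"
	"strings"
)

// setPath (hypothetical) sets a dot-separated key in a JSON object.
// It creates missing objects and replaces non-object values along the path.
func setPath(body, path string, value any) (string, error) {
	root := map[string]any{}
	if err := json.Unmarshal([]byte(body), &root); err != nil {
		return "", err
	}
	keys := strings.Split(path, ".")
	node := root
	for _, key := range keys[:len(keys)-1] {
		child, ok := node[key].(map[string]any)
		if !ok {
			child = map[string]any{}
			node[key] = child
		}
		node = child
	}
	node[keys[len(keys)-1]] = value
	out, err := json.Marshal(root) // map keys are written in sorted order
	return string(out), err
}

func main() {
	// Assumed JSON keys for the made-up Foo params.
	body := `{"id":"id_xxxx","data":{"first_name":"John"}}`
	out, err := setPath(body, "data.last_name", "Doe")
	if err != nil {
		panic(err)
	}
	fmt.Println(out) // {"data":{"first_name":"John","last_name":"Doe"},"id":"id_xxxx"}
}
```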

#### Undocumented response properties

To access undocumented response properties, read the raw JSON as a string. In these calls, `message` is a response struct, such as the result of `client.Messages.New()`:

* **A property that the struct doesn’t define:** Call `message.JSON.ExtraFields["my_field"].Raw()`. `ExtraFields` is a `map[string]respjson.Field`.
* **A property that the struct defines:** Call `Raw()` on its `JSON` entry, as in `message.JSON.ID.Raw()`.
* **The whole response:** Call `message.RawJSON()`.

## Semantic versioning

This package generally follows [SemVer](https://semver.org/spec/v2.0.0.html) conventions, though certain backward-incompatible changes may be released as minor versions:

1. Changes to library internals that are technically public but not intended or documented for external use.
2. Changes that aren’t expected to impact the vast majority of users in practice.

Backward compatibility is taken seriously to ensure you can rely on a smooth upgrade experience.

Every request to the Claude API uses an API version. With this SDK, your requests use the API version that was current when your SDK’s major version was released, so you move to a new API version by upgrading to a new major version. Version 2.0.0 is the first to use `2026-10-21`. Its module path is `github.com/anthropics/anthropic-sdk-go/v2`. See [Migrating to API version 2026-10-21](https://platform.claude.com/docs/en/api/migration-2026-10-21#upgrade) for how to upgrade.

Your feedback is welcome; open an [issue](https://github.com/anthropics/anthropic-sdk-go/issues) with questions, bugs, or suggestions.

## Additional resources

* [GitHub repository](https://github.com/anthropics/anthropic-sdk-go)
* [Go package documentation](https://pkg.go.dev/github.com/anthropics/anthropic-sdk-go/v2)
* [Go API Reference](https://platform.claude.com/docs/en/api/go)
* [Streaming Messages](https://platform.claude.com/docs/en/build-with-claude/streaming)