---
title: Java SDK
url: https://platform.claude.com/docs/en/cli-sdks-libraries/sdks/java
description: Install and configure the Anthropic Java SDK with builder patterns and async support
---

The Anthropic Java SDK provides convenient access to the Claude API from applications written in Java. It uses the builder pattern for creating requests and supports both synchronous and asynchronous operations.

<Info>
  This page covers what’s specific to the Java SDK. To use Claude’s features, such as tools and structured outputs, see the guides in the [Features overview](https://platform.claude.com/docs/en/build-with-claude/overview). For every API method and parameter, see the [Java API Reference](https://platform.claude.com/docs/en/api/java).
</Info>

## Installation

<Tabs>
  <Tab title="Gradle">
    ```kotlin
    implementation("com.anthropic:anthropic-java:3.27.0")
    ```
  </Tab>

  <Tab title="Maven">
    ```xml
    <dependency>
        <groupId>com.anthropic</groupId>
        <artifactId>anthropic-java</artifactId>
        <version>3.27.0</version>
    </dependency>
    ```
  </Tab>
</Tabs>

### Add-ons

Cloud platform integrations and the client-side MCP helpers ship as separate add-on artifacts. Install an add-on alongside `anthropic-java`, which provides `AnthropicOkHttpClient`. Use the same version for both. This example adds the client-side MCP helpers:

<Tabs>
  <Tab title="Gradle">
    ```kotlin
    implementation("com.anthropic:anthropic-java:3.27.0")
    implementation("com.anthropic:anthropic-java-mcp:3.27.0")
    ```
  </Tab>

  <Tab title="Maven">
    ```xml
    <dependency>
        <groupId>com.anthropic</groupId>
        <artifactId>anthropic-java</artifactId>
        <version>3.27.0</version>
    </dependency>
    <dependency>
        <groupId>com.anthropic</groupId>
        <artifactId>anthropic-java-mcp</artifactId>
        <version>3.27.0</version>
    </dependency>
    ```
  </Tab>
</Tabs>

For another add-on, replace `anthropic-java-mcp` with its artifact name. [Platform integrations](https://platform.claude.com/docs/en/cli-sdks-libraries/sdks/java#platform-integrations) lists the artifact for each cloud platform. [Client-side MCP helpers](https://platform.claude.com/docs/en/agents-and-tools/mcp-connector#client-side-mcp-helpers) covers `anthropic-java-mcp` and the Java version it requires.

## Requirements

This library requires Java 8 or later.

<Note>
  The SDK supports Java 8 and later. Code examples in this documentation are written as [JDK 25 compact source files](https://openjdk.org/jeps/512), using a bare `void main()` entry point and `IO.println()` for output. The API calls themselves are identical on every supported JDK; to compile an example on an earlier version, replace `IO.println(...)` with `System.out.println(...)` and place the body inside `public static void main(String[] args)` within a class.
</Note>

## Quick start

```java
import com.anthropic.client.AnthropicClient;
import com.anthropic.client.okhttp.AnthropicOkHttpClient;
import com.anthropic.models.messages.Message;
import com.anthropic.models.messages.MessageCreateParams;
import com.anthropic.models.messages.Model;

// Configures using the `anthropic.apiKey`, `anthropic.authToken`, and `anthropic.baseUrl` system properties
// Or configures using the `ANTHROPIC_API_KEY`, `ANTHROPIC_AUTH_TOKEN`, and `ANTHROPIC_BASE_URL` environment variables
AnthropicClient client = AnthropicOkHttpClient.fromEnv();

MessageCreateParams params = MessageCreateParams.builder()
    .maxTokens(1024L)
    .addUserMessage("Hello, Claude")
    .model(Model.CLAUDE_OPUS_5_6)
    .build();

Message message = client.messages().create(params);

message.content().forEach(contentBlock ->
    contentBlock.text().ifPresent(textBlock -> IO.println(textBlock.text())));
```

## Client configuration

### API key setup

Configure the client using system properties or environment variables:

```java
import com.anthropic.client.AnthropicClient;
import com.anthropic.client.okhttp.AnthropicOkHttpClient;

// Configures using the `anthropic.apiKey`, `anthropic.authToken`, and `anthropic.baseUrl` system properties
// Or configures using the `ANTHROPIC_API_KEY`, `ANTHROPIC_AUTH_TOKEN`, and `ANTHROPIC_BASE_URL` environment variables
AnthropicClient client = AnthropicOkHttpClient.fromEnv();
```

Or configure manually:

```java
import com.anthropic.client.AnthropicClient;
import com.anthropic.client.okhttp.AnthropicOkHttpClient;

AnthropicClient client = AnthropicOkHttpClient.builder()
    .apiKey("my-anthropic-api-key")
    .build();
```

Or use a combination of both approaches:

```java
import com.anthropic.client.AnthropicClient;
import com.anthropic.client.okhttp.AnthropicOkHttpClient;

AnthropicClient client = AnthropicOkHttpClient.builder()
    // Configures using system properties or environment variables
    .fromEnv()
    .apiKey("my-anthropic-api-key")
    .build();
```

For authentication options, including Workload Identity Federation, see [Authentication](https://platform.claude.com/docs/en/manage-claude/authentication). If your API key is a [personal or service account key](https://platform.claude.com/docs/en/manage-claude/api-keys#key-types) scoped to the organization, set the workspace ID in the `anthropic-workspace-id` request header. For this SDK’s per-request option, see [Select a workspace](https://platform.claude.com/docs/en/manage-claude/api-keys#select-a-workspace) on the Developer API keys page.

### Configuration options

The options in this table set the credential and the base URL. Other sections cover more options, such as [request timeouts](https://platform.claude.com/docs/en/cli-sdks-libraries/sdks/java#timeouts) and [retry settings](https://platform.claude.com/docs/en/cli-sdks-libraries/sdks/java#retries).

| Builder method | System property | Environment variable | Default value |
| ----- | ----- | ----- | ----- |
| `apiKey()` | `anthropic.apiKey` | `ANTHROPIC_API_KEY` | None |
| `authToken()` | `anthropic.authToken` | `ANTHROPIC_AUTH_TOKEN` | None |
| `baseUrl()` | `anthropic.baseUrl` | `ANTHROPIC_BASE_URL` | `"https://api.anthropic.com"` |

Each system property takes precedence over the environment variable in the same row. If you set a credential outside your code, use its environment variable instead of the `-D` flag, because other users of the same computer might be able to read the command line.
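
The per-row precedence rule can be sketched with the standard library alone. The `SettingLookup` class and its `resolve` method are hypothetical names for illustration, not part of the SDK, and the sketch ignores other credential sources:

```java
import java.util.Map;
import java.util.Optional;
import java.util.Properties;

// Hypothetical helper, not an SDK class
class SettingLookup {

    // Returns the system property if it is set, otherwise the environment variable, otherwise empty
    static Optional<String> resolve(
            Properties properties, String propertyName, Map<String, String> env, String envName) {
        String fromProperty = properties.getProperty(propertyName);
        if (fromProperty != null) {
            return Optional.of(fromProperty);
        }
        return Optional.ofNullable(env.get(envName));
    }
}
```

For the base URL row, you would pass `System.getProperties()`, `"anthropic.baseUrl"`, `System.getenv()`, and `"ANTHROPIC_BASE_URL"`, then fall back to the default with `orElse("https://api.anthropic.com")`.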

To call the API, the client needs a credential. Without one, the API returns a 401 error. `fromEnv()` can find one from a [CLI sign-in](https://platform.claude.com/docs/en/cli-sdks-libraries/cli/authentication) or [Workload Identity Federation](https://platform.claude.com/docs/en/manage-claude/workload-identity-federation), so you don’t have to set one with these options.

To pass a credential yourself, give `authToken()` an access token, such as one that federation issues, or give `apiKey()` a [Developer API key](https://platform.claude.com/docs/en/manage-claude/api-keys). For which source wins, see the SDK’s [credential precedence](https://platform.claude.com/docs/en/manage-claude/wif-reference#credential-precedence).

<Tip>
  Don’t create more than one client in the same application. Each client has a connection pool and thread pools, which are more efficient to share between requests.
</Tip>

### Modifying configuration

To temporarily use a modified client configuration while reusing the same connection and thread pools, call `withOptions()` on any client or service:

```java
import com.anthropic.client.AnthropicClient;
import com.anthropic.client.okhttp.AnthropicOkHttpClient;

AnthropicClient client = AnthropicOkHttpClient.fromEnv();

AnthropicClient clientWithOptions = client.withOptions(optionsBuilder -> {
    optionsBuilder.baseUrl("https://example.com");
    optionsBuilder.maxRetries(42);
});
```

The `withOptions()` method does not affect the original client or service.

## Async usage

The default client is synchronous. To switch to asynchronous execution, call the `async()` method:

```java
import com.anthropic.client.AnthropicClient;
import com.anthropic.client.okhttp.AnthropicOkHttpClient;
import com.anthropic.models.messages.Message;
import com.anthropic.models.messages.MessageCreateParams;
import com.anthropic.models.messages.Model;
import java.util.concurrent.CompletableFuture;

AnthropicClient client = AnthropicOkHttpClient.fromEnv();

MessageCreateParams params = MessageCreateParams.builder()
    .maxTokens(1024L)
    .addUserMessage("Hello, Claude")
    .model(Model.CLAUDE_OPUS_5_6)
    .build();

CompletableFuture<Message> message = client.async().messages().create(params);
```

Or create an asynchronous client from the beginning:

```java
import com.anthropic.client.AnthropicClientAsync;
import com.anthropic.client.okhttp.AnthropicOkHttpClientAsync;
import com.anthropic.models.messages.Message;
import com.anthropic.models.messages.MessageCreateParams;
import com.anthropic.models.messages.Model;
import java.util.concurrent.CompletableFuture;

AnthropicClientAsync client = AnthropicOkHttpClientAsync.fromEnv();

MessageCreateParams params = MessageCreateParams.builder()
    .maxTokens(1024L)
    .addUserMessage("Hello, Claude")
    .model(Model.CLAUDE_OPUS_5_6)
    .build();

CompletableFuture<Message> message = client.messages().create(params);
```

The asynchronous client supports the same options as the synchronous one, but most of its methods return a `CompletableFuture`.

On Java 9 or later, canceling a call’s future also aborts its HTTP request and stops any retries.

### Choose where async callbacks run

Each client has a completion executor, which starts async requests and processes their responses. When a call completes, that executor also runs the callbacks that you chained onto its future with methods such as `thenApply`. A callback that you add after the future has completed runs on the thread that adds it. Methods with an `Async` suffix, such as `thenApplyAsync`, don’t use the completion executor. Handlers for [async streams](https://platform.claude.com/docs/en/cli-sdks-libraries/sdks/java#asynchronous-streaming) run on the `streamHandlerExecutor` instead.
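
A minimal sketch of this `thenApply` behavior, using a plain `CompletableFuture` in place of an SDK call. The `CallbackThreads` class is hypothetical, and the thread named `completer` is an assumed stand-in for the completion executor:

```java
import java.util.Arrays;
import java.util.List;
import java.util.concurrent.CompletableFuture;
import java.util.concurrent.ExecutorService;
import java.util.concurrent.Executors;

// Hypothetical demo class, not an SDK class
class CallbackThreads {

    // Returns the names of the threads that ran the early and the late callback
    static List<String> observe() {
        // Stand-in for the client's completion executor
        ExecutorService completer =
            Executors.newSingleThreadExecutor(task -> new Thread(task, "completer"));
        try {
            CompletableFuture<String> call = new CompletableFuture<>();

            // Chained before completion: runs on the thread that completes the future
            CompletableFuture<String> early =
                call.thenApply(value -> Thread.currentThread().getName());
            completer.execute(() -> call.complete("response"));
            String earlyThread = early.join();

            // Chained after completion: runs on the thread that adds it
            String lateThread = call.thenApply(value -> Thread.currentThread().getName()).join();

            return Arrays.asList(earlyThread, lateThread);
        } finally {
            completer.shutdown();
        }
    }
}
```

The first name in the result is `completer`, and the second is the name of the thread that called `observe()`.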

By default, the completion executor has up to 64 threads. When all 64 are busy, for example with callbacks that block, work runs on the thread that submits it. That can block the thread that made the call or one of the HTTP client’s threads.
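
One way to reproduce this fallback is a bounded `ThreadPoolExecutor` with `CallerRunsPolicy`. That setup is an assumption chosen to illustrate the effect, not necessarily how the SDK builds its executor, and `SaturatedPool` is a hypothetical name:

```java
import java.util.concurrent.CountDownLatch;
import java.util.concurrent.SynchronousQueue;
import java.util.concurrent.ThreadPoolExecutor;
import java.util.concurrent.TimeUnit;
import java.util.concurrent.atomic.AtomicReference;

// Hypothetical demo class, not an SDK class
class SaturatedPool {

    // Returns true if a task submitted to a fully busy pool ran on the submitting thread
    static boolean runsOnSubmitter(int maxThreads) {
        // Assumed setup: no task buffering, and rejected tasks run on the caller
        ThreadPoolExecutor pool = new ThreadPoolExecutor(
            0, maxThreads, 60L, TimeUnit.SECONDS,
            new SynchronousQueue<>(), new ThreadPoolExecutor.CallerRunsPolicy());
        CountDownLatch release = new CountDownLatch(1);
        try {
            // Occupy every thread, as blocking callbacks would
            for (int i = 0; i < maxThreads; i++) {
                pool.execute(() -> {
                    try {
                        release.await();
                    } catch (InterruptedException e) {
                        Thread.currentThread().interrupt();
                    }
                });
            }

            // No thread is free, so this task runs inside the execute() call
            AtomicReference<Thread> runner = new AtomicReference<>();
            pool.execute(() -> runner.set(Thread.currentThread()));
            return runner.get() == Thread.currentThread();
        } finally {
            release.countDown();
            pool.shutdown();
        }
    }
}
```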

If your callbacks block, for example to query a database, pass your own executor with the `completionExecutor` method, available in the [latest version of the Java SDK](https://platform.claude.com/docs/en/cli-sdks-libraries/sdks/java#installation):

```java
import com.anthropic.client.AnthropicClientAsync;
import com.anthropic.client.okhttp.AnthropicOkHttpClientAsync;
import java.util.concurrent.Executors;

AnthropicClientAsync client = AnthropicOkHttpClientAsync.builder()
    .fromEnv()
    .completionExecutor(Executors.newVirtualThreadPerTaskExecutor())
    .build();
```

Virtual threads require Java 21 or later. On earlier versions, use `Executors.newCachedThreadPool()`.

Don’t pass the same bounded executor to `completionExecutor` and `streamHandlerExecutor`. Each async stream holds a `streamHandlerExecutor` thread until it ends, so a few streams could take every thread and delay all other async calls.
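
The risk can be sketched with a fixed pool in which blocking tasks stand in for open streams and a short task stands in for another async call. The `SharedPool` class and the one-second wait are assumptions for illustration:

```java
import java.util.concurrent.CountDownLatch;
import java.util.concurrent.ExecutorService;
import java.util.concurrent.Executors;
import java.util.concurrent.TimeUnit;

// Hypothetical demo class, not an SDK class
class SharedPool {

    // Returns true if a short task gets a thread while the simulated streams are still open
    static boolean callRunsDuringStreams(int threads, int streams) {
        ExecutorService shared = Executors.newFixedThreadPool(threads);
        CountDownLatch streamsEnd = new CountDownLatch(1);
        CountDownLatch callRan = new CountDownLatch(1);
        try {
            // Each simulated stream holds its thread until streamsEnd is released
            for (int i = 0; i < streams; i++) {
                shared.execute(() -> {
                    try {
                        streamsEnd.await();
                    } catch (InterruptedException e) {
                        Thread.currentThread().interrupt();
                    }
                });
            }
            shared.execute(callRan::countDown);
            // Assumed wait limit for the demo
            return callRan.await(1, TimeUnit.SECONDS);
        } catch (InterruptedException e) {
            Thread.currentThread().interrupt();
            return false;
        } finally {
            streamsEnd.countDown();
            shared.shutdown();
        }
    }
}
```

As soon as the number of streams reaches the number of threads, the short task waits in the queue until a stream ends.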

If your executor is an `ExecutorService`, closing the client shuts it down. Don’t share that executor with other clients or with the rest of your application.

Wait for async calls to finish before you close the client. Otherwise, a call can fail with `RejectedExecutionException`.
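
One way to wait is to keep the futures in a list and join all of them first. In this sketch, `PendingCalls` and `awaitAll` are hypothetical names, not SDK APIs:

```java
import java.util.List;
import java.util.concurrent.CompletableFuture;
import java.util.stream.Collectors;

// Hypothetical helper, not an SDK class
class PendingCalls {

    // Blocks until every future has finished, then returns the results in order
    static <T> List<T> awaitAll(List<CompletableFuture<T>> calls) {
        // allOf completes only after all futures complete, even if some of them fail.
        // If any failed, join() throws a CompletionException here.
        CompletableFuture.allOf(calls.toArray(new CompletableFuture<?>[0])).join();
        return calls.stream().map(CompletableFuture::join).collect(Collectors.toList());
    }
}
```

Call `awaitAll` in a `try` block and close the client in the matching `finally` block, so the client also closes when a call fails.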

## Streaming

The SDK defines methods that return a response as a stream of “chunks,” so you can process each chunk as soon as it arrives instead of waiting for the full response.

### Synchronous streaming

For synchronous clients, streaming methods return `StreamResponse`:

```java
import com.anthropic.core.http.StreamResponse;
import com.anthropic.models.messages.RawMessageStreamEvent;

try (StreamResponse<RawMessageStreamEvent> streamResponse = client.messages().createStreaming(params)) {
    streamResponse.stream().forEach(chunk -> {
        IO.println(chunk);
    });
    IO.println("No more chunks!");
}
```

### Asynchronous streaming

For asynchronous clients, streaming methods return `AsyncStreamResponse`:

```java
import com.anthropic.core.http.AsyncStreamResponse;
import com.anthropic.models.messages.RawMessageStreamEvent;
import java.util.Optional;

client.async().messages().createStreaming(params).subscribe(chunk -> {
    IO.println(chunk);
});

// If you need to handle errors or completion of the stream
client.async().messages().createStreaming(params).subscribe(new AsyncStreamResponse.Handler<>() {
    @Override
    public void onNext(RawMessageStreamEvent chunk) {
        IO.println(chunk);
    }

    @Override
    public void onComplete(Optional<Throwable> error) {
        if (error.isPresent()) {
            IO.println("Something went wrong!");
            throw new RuntimeException(error.get());
        } else {
            IO.println("No more chunks!");
        }
    }
});

// Or use futures
client.async().messages().createStreaming(params)
    .subscribe(chunk -> {
        IO.println(chunk);
    })
    .onCompleteFuture()
    .whenComplete((unused, error) -> {
        if (error != null) {
            IO.println("Something went wrong!");
            throw new RuntimeException(error);
        } else {
            IO.println("No more chunks!");
        }
    });
```

Async streaming uses a dedicated per-client cached thread pool `Executor` to stream without blocking the current thread. To use a different `Executor`:

```java
import java.util.concurrent.Executor;
import java.util.concurrent.Executors;

Executor executor = Executors.newFixedThreadPool(4);
client.async().messages().createStreaming(params).subscribe(
    chunk -> IO.println(chunk), executor
);
```

Or configure the client globally using the `streamHandlerExecutor` method:

```java
import com.anthropic.client.AnthropicClient;
import com.anthropic.client.okhttp.AnthropicOkHttpClient;
import java.util.concurrent.Executors;

AnthropicClient client = AnthropicOkHttpClient.builder()
    .fromEnv()
    .streamHandlerExecutor(Executors.newFixedThreadPool(4))
    .build();
```

### Streaming with message accumulator

A `MessageAccumulator` records the stream’s events as you process them and builds a `Message` object similar to the one the non-streaming API returns.

For a synchronous response, add a `Stream.peek()` call to the stream pipeline to accumulate each event:

```java
import com.anthropic.core.http.StreamResponse;
import com.anthropic.helpers.MessageAccumulator;
import com.anthropic.models.messages.Message;
import com.anthropic.models.messages.RawMessageStreamEvent;

MessageAccumulator messageAccumulator = MessageAccumulator.create();

try (StreamResponse<RawMessageStreamEvent> streamResponse =
         client.messages().createStreaming(createParams)) {
    streamResponse.stream()
        .peek(messageAccumulator::accumulate)
        .flatMap(event -> event.contentBlockDelta().stream())
        .flatMap(deltaEvent -> deltaEvent.delta().text().stream())
        .forEach(textDelta -> IO.print(textDelta.text()));
}

Message message = messageAccumulator.message();
```

For an asynchronous response, add the `MessageAccumulator` to the `subscribe()` call:

```java
import com.anthropic.helpers.MessageAccumulator;
import com.anthropic.models.messages.Message;

MessageAccumulator messageAccumulator = MessageAccumulator.create();

client.async().messages()
    .createStreaming(createParams)
    .subscribe(event -> messageAccumulator.accumulate(event).contentBlockDelta().stream()
        .flatMap(deltaEvent -> deltaEvent.delta().text().stream())
        .forEach(textDelta -> IO.print(textDelta.text())))
    .onCompleteFuture()
    .join();

Message message = messageAccumulator.message();
```

To accumulate a `BetaMessage` object, use `BetaMessageAccumulator`, which works the same way as `MessageAccumulator`.

## Structured outputs

For a first example, see [Structured outputs](https://platform.claude.com/docs/en/build-with-claude/structured-outputs). For more options, see [Java SDK helpers](https://platform.claude.com/docs/en/build-with-claude/structured-outputs/sdk-helpers#java).

## Tool use

[Tool use with Claude](https://platform.claude.com/docs/en/agents-and-tools/tool-use/overview) lets you integrate external tools and functions directly into the AI model’s responses. Instead of producing plain text, the model can output instructions (with parameters) for calling a tool or function when appropriate. You define JSON schemas for tools, and the model uses the schemas to determine when and how to use these tools.

Tool use supports a “strict” mode, which makes the model’s JSON output follow the JSON schema that you provide in the input parameters.

The SDK can derive a tool and its parameters automatically from the structure of an arbitrary Java class: the class’s name (converted to snake case) provides the tool name, and the class’s fields define the tool’s parameters.

<Note>
  Declare your tool classes as top-level classes or `static` nested classes. The SDK uses the Jackson Databind library (`com.fasterxml.jackson.databind`) to deserialize tool inputs into instances of your class, and Jackson cannot instantiate non-static inner classes.
</Note>

### Defining tools with annotations

```java
import com.fasterxml.jackson.annotation.JsonClassDescription;
import com.fasterxml.jackson.annotation.JsonPropertyDescription;

enum Unit {
    CELSIUS,
    FAHRENHEIT;

    @Override
    public String toString() {
        return switch (this) {
            case CELSIUS -> "C";
            case FAHRENHEIT -> "F";
        };
    }

    public double fromKelvin(double temperatureK) {
        return switch (this) {
            case CELSIUS -> temperatureK - 273.15;
            case FAHRENHEIT -> (temperatureK - 273.15) * 1.8 + 32.0;
        };
    }
}

@JsonClassDescription("Get the weather in a given location")
static class GetWeather {

    @JsonPropertyDescription("The city and state, e.g. San Francisco, CA")
    public String location;

    @JsonPropertyDescription("The unit of temperature")
    public Unit unit;

    public Weather execute() {
        double temperatureK = switch (location) {
            case "San Francisco, CA" -> 300.0;
            case "New York, NY" -> 310.0;
            case "Dallas, TX" -> 305.0;
            default -> 295;
        };
        return new Weather(String.format("%.0f%s", unit.fromKelvin(temperatureK), unit));
    }
}

static class Weather {

    public String temperature;

    public Weather(String temperature) {
        this.temperature = temperature;
    }
}
```

### Calling tools

After you define your tool classes, add them to the message parameters with `MessageCreateParams.Builder.addTool(Class<T>)`. When the model’s response requests a tool, use `BetaToolUseBlock.input(Class<T>)` to parse the tool’s JSON parameters into an instance of your tool class, and then call the tool.

After calling the tool, use `BetaToolResultBlockParam.Builder.contentAsJson(Object)` to pass the tool’s result back to the AI model:

```java
import com.anthropic.client.AnthropicClient;
import com.anthropic.client.okhttp.AnthropicOkHttpClient;
import com.anthropic.models.beta.messages.*;
import com.anthropic.models.messages.Model;
import java.util.List;

AnthropicClient client = AnthropicOkHttpClient.fromEnv();

MessageCreateParams.Builder createParamsBuilder = MessageCreateParams.builder()
    .model(Model.CLAUDE_OPUS_5_6)
    .maxTokens(2048)
    .addTool(GetWeather.class)
    .addUserMessage("What's the temperature in New York?");

BetaMessage response = client.beta().messages().create(createParamsBuilder.build());

// Claude can ask for more tools after it gets tool results, so keep looping.
while (response.stopReason().map(BetaStopReason.TOOL_USE::equals).orElse(false)) {
    List<BetaContentBlockParam> toolResults = response.content().stream()
        .flatMap(contentBlock -> contentBlock.toolUse().stream())
        .map(toolUseBlock -> BetaContentBlockParam.ofToolResult(BetaToolResultBlockParam.builder()
            .toolUseId(toolUseBlock.id())
            .contentAsJson(callTool(toolUseBlock))
            .build()))
        .toList();

    createParamsBuilder
        // Add Claude's response unchanged, including any thinking blocks.
        .addMessage(response)
        // Add one user message with one tool_result per tool_use block.
        .addUserMessageOfContentBlockParams(toolResults);

    response = client.beta().messages().create(createParamsBuilder.build());
}

response.content().stream()
    .flatMap(contentBlock -> contentBlock.text().stream())
    .forEach(textBlock -> IO.println(textBlock.text()));

private static Object callTool(BetaToolUseBlock toolUseBlock) {
    if (!"get_weather".equals(toolUseBlock.name())) {
        throw new IllegalArgumentException("Unknown tool: " + toolUseBlock.name());
    }

    GetWeather tool = toolUseBlock.input(GetWeather.class);
    return tool != null ? tool.execute() : new Weather("unknown");
}
```

If you don’t need custom control over tool execution, use the SDK’s tool runner, which runs your tools and sends the results for you. See [Tool runner (SDK)](https://platform.claude.com/docs/en/agents-and-tools/tool-use/tool-runner).

### Tool name conversion

Each tool’s name comes from the simple name of your tool class. Claude’s tool calls carry this name, and `toolUseBlock.name()` returns it. The SDK converts camel case to snake case, so `GetWeather` becomes `get_weather`. Every letter becomes lowercase. The characters around each uppercase letter decide whether an underscore goes before it:

* After a lowercase letter, the SDK adds one: `ParseJSON` becomes `parse_json`.
* After an uppercase letter and before a lowercase letter, it adds one: `MyJSONParser` becomes `my_json_parser`.
* In all other cases, such as after a digit, it adds none: `S3Upload` becomes `s3upload`.
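
These rules can be sketched as a small function, which is handy for predicting the name to compare against `toolUseBlock.name()`. The `ToolNames` class and `toSnakeCase` method are hypothetical and follow only the rules listed here, not the SDK’s source:

```java
// Hypothetical helper, not an SDK class
class ToolNames {

    static String toSnakeCase(String simpleName) {
        StringBuilder result = new StringBuilder();
        for (int i = 0; i < simpleName.length(); i++) {
            char current = simpleName.charAt(i);
            if (i > 0 && Character.isUpperCase(current)) {
                char previous = simpleName.charAt(i - 1);
                boolean nextIsLower = i + 1 < simpleName.length()
                    && Character.isLowerCase(simpleName.charAt(i + 1));
                // Underscore after a lowercase letter, or at the start of a word that follows an acronym
                if (Character.isLowerCase(previous)
                        || (Character.isUpperCase(previous) && nextIsLower)) {
                    result.append('_');
                }
            }
            result.append(Character.toLowerCase(current));
        }
        return result.toString();
    }
}
```

For example, `ToolNames.toSnakeCase("MyJSONParser")` returns `my_json_parser`.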

To use a different name, annotate the class with `@JsonTypeName`. The SDK uses that value as written.

### Local tool JSON schema validation

The builder of the beta `MessageCreateParams` class has an `addTool()` method that takes a tool class. By default, it checks the JSON schema that the SDK derives from the class. It throws an `IllegalArgumentException` for anything that the check doesn’t allow, such as `minimum` or a `Map` field. The check is close to the API’s [supported subset of JSON Schema](https://platform.claude.com/docs/en/build-with-claude/structured-outputs/schema-rules#json-schema-limitations), but it isn’t the same. For example, it rejects `pattern` and `default`. To leave the check to the API for one tool, also pass `JsonSchemaLocalValidation.NO`:

```java
import com.anthropic.core.JsonSchemaLocalValidation;
import com.anthropic.models.beta.messages.MessageCreateParams;
import com.anthropic.models.messages.Model;

MessageCreateParams.Builder createParamsBuilder = MessageCreateParams.builder()
    .model(Model.CLAUDE_OPUS_5_6)
    .maxTokens(2048)
    .addTool(GetWeather.class, JsonSchemaLocalValidation.NO)
    .addUserMessage("What's the temperature in New York?");
```

### Annotating tool classes

Use these annotations to control what the generated JSON schema says about a tool:

* `@JsonClassDescription` - Add a description to a tool class detailing when and how to use that tool.
* `@JsonTypeName` - Set the tool name to something other than the simple name of the class converted to snake case.
* `@JsonPropertyDescription` - Add a detailed description to a tool parameter.
* `@JsonIgnore` - Exclude a `public` field or getter method from the generated JSON schema for a tool’s parameters.
* `@JsonProperty` - Include a non-`public` field or getter method in the generated JSON schema for a tool’s parameters.
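
A minimal declaration that combines these annotations might look like the following. The class, the tool name, and the fields are hypothetical:

```java
import com.fasterxml.jackson.annotation.JsonClassDescription;
import com.fasterxml.jackson.annotation.JsonIgnore;
import com.fasterxml.jackson.annotation.JsonProperty;
import com.fasterxml.jackson.annotation.JsonPropertyDescription;
import com.fasterxml.jackson.annotation.JsonTypeName;

// Hypothetical tool: the name is "upload_to_s3" instead of the derived "s3upload"
@JsonTypeName("upload_to_s3")
@JsonClassDescription("Upload a local file to a storage bucket")
static class S3Upload {

    // Public field: part of the schema by default
    @JsonPropertyDescription("The path of the file to upload")
    public String path;

    // Non-public field: part of the schema because of @JsonProperty
    @JsonProperty
    @JsonPropertyDescription("The name of the target bucket")
    private String bucket;

    // Public field: left out of the schema because of @JsonIgnore
    @JsonIgnore
    public int attempts;
}
```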

## Message batches

The SDK supports [Batch processing](https://platform.claude.com/docs/en/build-with-claude/batch-processing) under the `client.messages().batches()` namespace. See [Pagination](https://platform.claude.com/docs/en/cli-sdks-libraries/sdks/java#pagination) for how to list and paginate through batches.

## File uploads

The SDK defines methods that accept files through the `MultipartField` class. You can upload from a local file:

```java
import com.anthropic.core.MultipartField;
import com.anthropic.models.files.FileMetadata;
import com.anthropic.models.files.FileUploadParams;
import java.io.InputStream;
import java.nio.file.Files;
import java.nio.file.Paths;

FileUploadParams params = FileUploadParams.builder()
    .file(
        MultipartField.<InputStream>builder()
            .value(Files.newInputStream(Paths.get("/path/to/file.pdf")))
            .filename("file.pdf")
            .contentType("application/pdf")
            .build()
    )
    .build();

FileMetadata fileMetadata = client.files().upload(params);
```

Or from any other `InputStream`, such as one opened from a URL:

```java
import com.anthropic.core.MultipartField;
import com.anthropic.models.files.FileMetadata;
import com.anthropic.models.files.FileUploadParams;
import java.io.InputStream;
import java.net.URI;

FileUploadParams params = FileUploadParams.builder()
    .file(
        MultipartField.<InputStream>builder()
            .value(URI.create("https://example.com/path/to/file").toURL().openStream())
            .filename("document.pdf")
            .contentType("application/pdf")
            .build()
    )
    .build();

FileMetadata fileMetadata = client.files().upload(params);
```

Or from in-memory bytes:

```java
import com.anthropic.core.MultipartField;
import com.anthropic.models.files.FileMetadata;
import com.anthropic.models.files.FileUploadParams;
import java.io.ByteArrayInputStream;
import java.io.InputStream;

FileUploadParams params = FileUploadParams.builder()
    .file(
        MultipartField.<InputStream>builder()
            .value(new ByteArrayInputStream("content".getBytes()))
            .filename("document.txt")
            .contentType("text/plain")
            .build()
    )
    .build();

FileMetadata fileMetadata = client.files().upload(params);
```

### Binary responses

For API responses that aren’t necessarily JSON, such as file downloads, the SDK defines methods that return the binary response unparsed:

```java
import com.anthropic.core.http.HttpResponse;

HttpResponse response = client.files().download("file_abc123");
```

To save the response content to a file:

```java
import com.anthropic.core.http.HttpResponse;
import java.nio.file.Files;
import java.nio.file.Paths;
import java.nio.file.StandardCopyOption;

try (HttpResponse response = client.files().download(params)) {
    Files.copy(
        response.body(),
        Paths.get(path),
        StandardCopyOption.REPLACE_EXISTING
    );
} catch (Exception e) {
    IO.println("Something went wrong!");
    throw new RuntimeException(e);
}
```

Or transfer the response content to any `OutputStream`:

```java
import com.anthropic.core.http.HttpResponse;
import java.nio.file.Files;
import java.nio.file.Paths;

try (HttpResponse response = client.files().download(params)) {
    response.body().transferTo(Files.newOutputStream(Paths.get(path)));
} catch (Exception e) {
    IO.println("Something went wrong!");
    throw new RuntimeException(e);
}
```

## Error handling

The SDK throws a subclass of `AnthropicException` when a request fails. Causes include a connection failure and an error response from the API. These exceptions are unchecked. [SDK error types](https://platform.claude.com/docs/en/api/errors#sdk-error-types) lists the cases (including errors in a stream), and [Handle errors](https://platform.claude.com/docs/en/api/handle-errors) shows how to catch these exceptions.

Each exception for an error response extends `AnthropicServiceException`. To read the response’s headers, catch that class and call `headers()`. For example, `e.headers().values("retry-after")` returns that header’s values as a list.
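
Because the list is empty when the header is absent, check it before you read a value. This sketch turns the list into a wait time, assuming the header holds a whole number of seconds. `RetryAfter` and `parseSeconds` are hypothetical names:

```java
import java.time.Duration;
import java.util.List;
import java.util.Optional;

// Hypothetical helper, not an SDK class
class RetryAfter {

    // Returns empty if the header is missing, negative, or not a whole number of seconds
    static Optional<Duration> parseSeconds(List<String> values) {
        if (values.isEmpty()) {
            return Optional.empty();
        }
        try {
            long seconds = Long.parseLong(values.get(0).trim());
            if (seconds < 0) {
                return Optional.empty();
            }
            return Optional.of(Duration.ofSeconds(seconds));
        } catch (NumberFormatException e) {
            // HTTP also allows a date in this header, which this sketch doesn't handle
            return Optional.empty();
        }
    }
}
```

In a `catch` block, you would call `RetryAfter.parseSeconds(e.headers().values("retry-after"))`.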

## Request IDs

When using [raw responses](https://platform.claude.com/docs/en/cli-sdks-libraries/sdks/java#raw-response-access), you can access the `request-id` response header using the `requestId()` method:

```java
import com.anthropic.core.http.HttpResponseFor;
import com.anthropic.models.messages.Message;
import java.util.Optional;

HttpResponseFor<Message> message = client.messages().withRawResponse().create(params);

Optional<String> requestId = message.requestId();
```

Include this ID when you report a request to Anthropic. For more information on debugging requests, see the [Request ID](https://platform.claude.com/docs/en/api/errors#request-id) section of the API errors page.

## Retries

By default, the SDK retries certain errors up to two times (three attempts in all).

The SDK retries the following error types:

* Connection errors and timeouts
* 408 Request Timeout
* 409 Conflict
* 429 Too Many Requests
* 5xx server errors

If a response has an `x-should-retry` header (`true` or `false`), the SDK follows it instead of the status. Between attempts, the SDK waits as long as the `retry-after` header says, or it uses a short exponential backoff.
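
The decision rules for responses can be sketched as follows. `RetryPolicy` is a hypothetical class, and the 500 ms base delay and 8 second cap are assumed values for illustration, not documented SDK settings. Connection errors and timeouts have no response, so the sketch doesn’t cover them:

```java
import java.time.Duration;

// Hypothetical helper, not an SDK class
class RetryPolicy {

    // Assumed values, for illustration only
    static final Duration BASE_DELAY = Duration.ofMillis(500);
    static final Duration MAX_DELAY = Duration.ofSeconds(8);

    // shouldRetryHeader is the x-should-retry value, or null if the header is absent
    static boolean shouldRetry(int status, String shouldRetryHeader) {
        if ("true".equals(shouldRetryHeader)) {
            return true;
        }
        if ("false".equals(shouldRetryHeader)) {
            return false;
        }
        return status == 408 || status == 409 || status == 429 || (status >= 500 && status < 600);
    }

    // retry counts from 0; retryAfter is the parsed retry-after value, or null if absent
    static Duration delay(int retry, Duration retryAfter) {
        if (retryAfter != null) {
            return retryAfter;
        }
        // Double the delay for each retry, limiting the shift so it can't overflow
        Duration backoff = BASE_DELAY.multipliedBy(1L << Math.min(retry, 10));
        return backoff.compareTo(MAX_DELAY) > 0 ? MAX_DELAY : backoff;
    }
}
```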

To set a custom number of retries, configure the client using the `maxRetries` method:

```java
import com.anthropic.client.AnthropicClient;
import com.anthropic.client.okhttp.AnthropicOkHttpClient;

AnthropicClient client = AnthropicOkHttpClient.builder()
    .fromEnv()
    .maxRetries(4)
    .build();
```

## Timeouts

Non-streaming requests time out after 10 minutes by default.

To set a custom timeout for a single request:

```java
import com.anthropic.core.RequestOptions;
import com.anthropic.models.messages.Message;
import java.time.Duration;

Message message = client
    .messages()
    .create(params, RequestOptions.builder()
        .timeout(Duration.ofSeconds(30))
        .build());
```

Or configure the default for all method calls at the client level:

```java
import com.anthropic.client.AnthropicClient;
import com.anthropic.client.okhttp.AnthropicOkHttpClient;
import java.time.Duration;

AnthropicClient client = AnthropicOkHttpClient.builder()
    .fromEnv()
    .timeout(Duration.ofSeconds(30))
    .build();
```

A stream that has started fails after 5 minutes with no data. To change that limit, pass `Timeout.builder().read(Duration.ofMinutes(15)).build()` as the `timeout` of the streaming request (`Duration.ZERO` means no limit). A `timeout` for the whole request, such as `Duration.ofSeconds(30)`, also ends any stream that runs longer than that.
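
A minimal sketch of those request options, assuming `Timeout` is in the `com.anthropic.core` package alongside `RequestOptions`. The variable name `streamOptions` is illustrative:

```java
import com.anthropic.core.RequestOptions;
import com.anthropic.core.Timeout; // Assumed package
import java.time.Duration;

// Allow up to 15 minutes without data before the stream fails
RequestOptions streamOptions = RequestOptions.builder()
    .timeout(Timeout.builder().read(Duration.ofMinutes(15)).build())
    .build();
```

You would then pass `streamOptions` as the second argument to `createStreaming()`, assuming it accepts `RequestOptions` the same way `create()` does.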

## Long requests

<Warning>
  Consider using [streaming](https://platform.claude.com/docs/en/cli-sdks-libraries/sdks/java#streaming) for longer-running requests.
</Warning>

Avoid setting a large `maxTokens` value without using streaming. Some networks might drop idle connections after a certain period of time, which can cause the request to fail or [time out](https://platform.claude.com/docs/en/cli-sdks-libraries/sdks/java#timeouts) without receiving a response from Anthropic. The SDK periodically pings the API to keep the connection alive and reduce the impact of these networks.

## Pagination

You can access paginated results either one page at a time or item by item across all pages.

### Auto-pagination

To iterate through the results across all pages, use the `autoPager()` method, which fetches more pages as needed:

```java
import com.anthropic.models.messages.batches.BatchListPage;
import com.anthropic.models.messages.batches.MessageBatch;

BatchListPage page = client.messages().batches().list();

// Process as an Iterable
for (MessageBatch batch : page.autoPager()) {
    IO.println(batch);
}

// Process as a Stream
page.autoPager()
    .stream()
    .limit(50)
    .forEach(batch -> IO.println(batch));
```

With the asynchronous client, `autoPager()` returns an `AsyncStreamResponse`:

```java
import com.anthropic.core.http.AsyncStreamResponse;
import com.anthropic.models.messages.batches.BatchListPageAsync;
import com.anthropic.models.messages.batches.MessageBatch;
import java.util.Optional;
import java.util.concurrent.CompletableFuture;

CompletableFuture<BatchListPageAsync> pageFuture = client.async().messages().batches().list();

pageFuture.thenAccept(page -> page.autoPager().subscribe(batch -> {
    IO.println(batch);
}));

// If you need to handle errors or completion of the stream
pageFuture.thenAccept(page -> page.autoPager().subscribe(new AsyncStreamResponse.Handler<>() {
    @Override
    public void onNext(MessageBatch batch) {
        IO.println(batch);
    }

    @Override
    public void onComplete(Optional<Throwable> error) {
        if (error.isPresent()) {
            IO.println("Something went wrong!");
            throw new RuntimeException(error.get());
        } else {
            IO.println("No more!");
        }
    }
}));

// Or use futures
pageFuture.thenAccept(page -> page.autoPager()
    .subscribe(batch -> {
        IO.println(batch);
    })
    .onCompleteFuture()
    .whenComplete((unused, error) -> {
        if (error != null) {
            IO.println("Something went wrong!");
            throw new RuntimeException(error);
        } else {
            IO.println("No more!");
        }
    }));
```

### Manual pagination

To access individual page items and manually request the next page:

```java
import com.anthropic.models.messages.batches.BatchListPage;
import com.anthropic.models.messages.batches.MessageBatch;

BatchListPage page = client.messages().batches().list();
while (true) {
    for (MessageBatch batch : page.items()) {
        IO.println(batch);
    }

    if (!page.hasNextPage()) {
        break;
    }

    page = page.nextPage();
}
```
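
Manual pagination is useful when you want to control exactly when the next page is requested. The following minimal sketch stops as soon as it has enough items. `Page`, `InMemoryPage`, and `Pages.take()` are hypothetical stand-ins, not SDK classes; `Page` only mirrors the `items()`, `hasNextPage()`, and `nextPage()` methods used above.

```java
import java.util.ArrayList;
import java.util.List;

// Hypothetical interface with the same three methods as the SDK's page objects
interface Page<T> {
    List<T> items();

    boolean hasNextPage();

    Page<T> nextPage();
}

// Hypothetical page backed by a list of lists instead of HTTP requests
final class InMemoryPage<T> implements Page<T> {
    private final List<List<T>> pages;
    private final int index;

    InMemoryPage(List<List<T>> pages, int index) {
        this.pages = pages;
        this.index = index;
    }

    @Override
    public List<T> items() {
        return pages.get(index);
    }

    @Override
    public boolean hasNextPage() {
        return index + 1 < pages.size();
    }

    @Override
    public Page<T> nextPage() {
        return new InMemoryPage<>(pages, index + 1);
    }
}

final class Pages {
    // Collects at most `limit` items, and calls nextPage() only if more are needed
    static <T> List<T> take(Page<T> first, int limit) {
        List<T> result = new ArrayList<>();
        Page<T> page = first;
        while (true) {
            for (T item : page.items()) {
                if (result.size() == limit) {
                    return result;
                }
                result.add(item);
            }
            if (result.size() == limit || !page.hasNextPage()) {
                return result;
            }
            page = page.nextPage();
        }
    }
}
```

Checking the limit before calling `nextPage()` avoids an extra request when the last item you need is at the end of a page.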

## Type system

### Immutability and builders

Request and response objects have no setters. Most of their classes have a builder and a `toBuilder()` method, which converts an instance back to a builder for making a modified copy. Unions and enum-like classes have neither. To create a union, call one of its static methods, such as `ContentBlockParam.ofText()`. For an enum-like class, such as `Model`, use its constants, or call `of()` for a value that has no constant.

```java
import com.anthropic.models.messages.MessageCreateParams;
import com.anthropic.models.messages.Model;

MessageCreateParams params = MessageCreateParams.builder()
    .maxTokens(1024L)
    .addUserMessage("Hello, Claude")
    .model(Model.CLAUDE_OPUS_5_6)
    .build();

// Create a modified copy using toBuilder()
MessageCreateParams modified = params.toBuilder()
    .maxTokens(2048L)
    .build();
```

Changing a builder doesn’t change an object that you already built, so `params` keeps its original values.
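
The following minimal sketch shows one common way to get this behavior: the built object copies the builder’s mutable state. `SampleParams` is a hypothetical class for illustration, not the SDK’s implementation.

```java
import java.util.ArrayList;
import java.util.List;

// Hypothetical immutable class with a builder and toBuilder()
final class SampleParams {
    private final long maxTokens;
    private final List<String> messages;

    private SampleParams(long maxTokens, List<String> messages) {
        this.maxTokens = maxTokens;
        // Unmodifiable copy, so later builder changes can't reach this object
        this.messages = List.copyOf(messages);
    }

    long maxTokens() {
        return maxTokens;
    }

    List<String> messages() {
        return messages;
    }

    static Builder builder() {
        return new Builder();
    }

    // Returns a new builder that starts from this object's values
    Builder toBuilder() {
        Builder builder = new Builder().maxTokens(maxTokens);
        messages.forEach(builder::addUserMessage);
        return builder;
    }

    static final class Builder {
        private Long maxTokens;
        private final List<String> messages = new ArrayList<>();

        Builder maxTokens(long value) {
            this.maxTokens = value;
            return this;
        }

        Builder addUserMessage(String message) {
            messages.add(message);
            return this;
        }

        SampleParams build() {
            if (maxTokens == null) {
                throw new IllegalStateException("maxTokens is required");
            }
            return new SampleParams(maxTokens, messages);
        }
    }
}
```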

### Requests and responses

To send a request to the Claude API, build an instance of the method’s `Params` class and pass it to the corresponding client method. The SDK deserializes the response into an instance of a Java class.

For example, `client.messages().create(...)` takes an instance of `MessageCreateParams` and returns an instance of `Message`.

### Undocumented parameters

To set undocumented parameters, call the `putAdditionalHeader()`, `putAdditionalQueryParam()`, or `putAdditionalBodyProperty()` method on the builder of a params class, such as `MessageCreateParams`:

```java
import com.anthropic.core.JsonValue;
import com.anthropic.models.messages.MessageCreateParams;
import com.anthropic.models.messages.Model;

MessageCreateParams params = MessageCreateParams.builder()
    .maxTokens(1024L)
    .addUserMessage("Hello, Claude")
    .model(Model.CLAUDE_OPUS_5_6)
    .putAdditionalHeader("Secret-Header", "42")
    .putAdditionalQueryParam("secret_query_param", "42")
    .putAdditionalBodyProperty("secretProperty", JsonValue.from("42"))
    .build();
```

To read these values from the built object, use the `_additionalHeaders()`, `_additionalQueryParams()`, and `_additionalBodyProperties()` methods.

<Warning>
  A value that you pass to a `putAdditional` method can replace a value that the client sets, such as a header. If you already set that name on the builder, the SDK can send both values. For security reasons, use these methods only with trusted input data.
</Warning>

To set undocumented parameters on nested header, query parameter, or body classes, call `putAdditionalProperty()` on the nested class’s builder:

```java
import com.anthropic.core.JsonValue;
import com.anthropic.models.messages.MessageCreateParams;
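import com.anthropic.models.messages.Metadata;
import com.anthropic.models.messages.Model;

MessageCreateParams params = MessageCreateParams.builder()
    .maxTokens(1024L)
    .addUserMessage("Hello, Claude")
    .model(Model.CLAUDE_OPUS_5_6)
    .metadata(
        Metadata.builder()
            .putAdditionalProperty("secretProperty", JsonValue.from("42"))
            .build()
    )
    .build();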
```

To read these properties from the nested object, use its `_additionalProperties()` method.

To set a documented JSON body parameter or property to a value that isn’t documented or that the SDK doesn’t support, pass a `JsonValue` object to its builder method:

```java
import com.anthropic.core.JsonValue;
import com.anthropic.models.messages.MessageCreateParams;
import com.anthropic.models.messages.Model;

MessageCreateParams params = MessageCreateParams.builder()
    .maxTokens(1024L)
    .addUserMessage("Hello, Claude")
    .model(Model.CLAUDE_OPUS_5_6)
    // For illustration: a string in place of the documented list
    .stopSequences(JsonValue.from("STOP"))
    .build();
```

This doesn’t work for `model`, `maxTokens`, or a non-null `thinking` value on a Messages request. The SDK reads these before it sends the request, so `create()` and `createStreaming()` throw an `AnthropicInvalidDataException`. For a model that has no constant, see [New or unreleased enum values](https://platform.claude.com/docs/en/cli-sdks-libraries/sdks/java#new-or-unreleased-enum-values).

### JsonValue creation

The most straightforward way to create a `JsonValue` is to call its `from(...)` method:

```java
import com.anthropic.core.JsonValue;
import java.util.List;
import java.util.Map;

// Create primitive JSON values
JsonValue nullValue = JsonValue.from(null);

JsonValue booleanValue = JsonValue.from(true);

JsonValue numberValue = JsonValue.from(42);

JsonValue stringValue = JsonValue.from("Hello World!");

// Create a JSON array value equivalent to `["Hello", "World"]`
JsonValue arrayValue = JsonValue.from(List.of("Hello", "World"));

// Create a JSON object value equivalent to `{ "a": 1, "b": 2 }`
JsonValue objectValue = JsonValue.from(Map.of("a", 1, "b", 2));

// Create a nested JSON value equivalent to:
// { "a": [1, 2], "b": [3, 4] }
JsonValue complexValue = JsonValue.from(Map.of("a", List.of(1, 2), "b", List.of(3, 4)));
```

### Forcibly omitting required parameters

Normally, a builder’s `build()` method throws an `IllegalStateException` if a required body parameter or property is unset. To forcibly omit one, pass `JsonMissing.of()` to its builder method:

```java
import com.anthropic.core.JsonMissing;
import com.anthropic.models.messages.MessageCreateParams;
import com.anthropic.models.messages.Model;

MessageCreateParams params = MessageCreateParams.builder()
    .maxTokens(1024L)
    .model(Model.CLAUDE_OPUS_5_6)
    // For illustration: omits messages, so create() gets an error from the API
    .messages(JsonMissing.of())
    .build();
```

This works for only some required parameters. On a Messages request, `create()` and `createStreaming()` throw an exception if you omit `model` or `maxTokens`. `createStreaming()` also throws one if you omit `messages`.

### Response properties

To access undocumented response properties, call the `_additionalProperties()` method:

```java
import com.anthropic.core.JsonValue;
import java.util.Map;

Map<String, JsonValue> additionalProperties = client
    .messages()
    .create(params)
    ._additionalProperties();

// `get` returns null if the response doesn't include this property, so check before using it
JsonValue secretPropertyValue = additionalProperties.get("secretProperty");

String result = secretPropertyValue.accept(new JsonValue.Visitor<>() {
    @Override
    public String visitNull() {
        return "It's null!";
    }

    @Override
    public String visitBoolean(boolean value) {
        return "It's a boolean!";
    }

    @Override
    public String visitNumber(Number value) {
        return "It's a number!";
    }

    // Other methods include `visitMissing`, `visitString`, `visitArray`, and `visitObject`
    // The default implementation of each unimplemented method delegates to `visitDefault`,
    // which throws by default, but can also be overridden
});
```

To access a property’s raw JSON value, call its `_`-prefixed method:

```java
import com.anthropic.core.JsonField;
import java.util.Optional;

JsonField<String> id = client.messages().create(params)._id();

if (id.isMissing()) {
    // The property is absent from the JSON response
} else if (id.isNull()) {
    // The property was set to literal null
} else {
    // Check if the value was provided as a string
    // Other methods include `asNumber()` and `asBoolean()`
    Optional<String> jsonString = id.asString();

    // If the value isn't the documented type, try to deserialize it into a custom type
    // `MyClass` is a placeholder for a class that you define
    Optional<MyClass> myObject = id.asUnknown().map(value -> value.convert(MyClass.class));
}
```
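
A plain Java `null` can’t tell an absent property from one that was set to literal null. The following minimal sketch models the same cases with a `Map` standing in for a parsed JSON object. `FieldState` is a hypothetical helper, not part of the SDK.

```java
import java.util.Map;

// Hypothetical helper that classifies one property of a parsed JSON object
final class FieldState {
    static String describe(Map<String, Object> json, String key) {
        // get() alone returns null in both of the first two cases
        if (!json.containsKey(key)) {
            return "missing"; // Corresponds to isMissing()
        }
        Object value = json.get(key);
        if (value == null) {
            return "null"; // Corresponds to isNull()
        }
        return value instanceof String ? "string" : "other type";
    }
}
```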

### Response validation

By default, the SDK does not throw an exception when the API returns a response that doesn’t match the expected type. It throws `AnthropicInvalidDataException` only if you directly access the mismatched property.

To check up front that the whole response is well-typed, call `validate()`:

```java
import com.anthropic.models.messages.Message;

Message message = client.messages().create(params).validate();
```

Or enable validation for a single request:

```java
import com.anthropic.core.RequestOptions;
import com.anthropic.models.messages.Message;

Message message = client
    .messages()
    .create(params, RequestOptions.builder()
        .responseValidation(true)
        .build());
```

Or configure the default for all method calls at the client level:

```java
import com.anthropic.client.AnthropicClient;
import com.anthropic.client.okhttp.AnthropicOkHttpClient;

AnthropicClient client = AnthropicOkHttpClient.builder()
    .fromEnv()
    .responseValidation(true)
    .build();
```
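
The difference between lazy and up-front validation is when the type check runs. The following minimal sketch illustrates the idea. `LazyMessage` and its `id` and `tokens` fields are hypothetical, and `IllegalStateException` stands in for `AnthropicInvalidDataException`.

```java
import java.util.Map;

// Hypothetical response wrapper that stores raw values without checking them
final class LazyMessage {
    private final Map<String, Object> raw;

    LazyMessage(Map<String, Object> raw) {
        this.raw = Map.copyOf(raw);
    }

    // Each accessor checks only its own property
    String id() {
        return require("id", String.class);
    }

    long tokens() {
        return require("tokens", Number.class).longValue();
    }

    // Calls every accessor, so any mismatch fails immediately
    LazyMessage validate() {
        id();
        tokens();
        return this;
    }

    private <T> T require(String name, Class<T> type) {
        Object value = raw.get(name);
        if (!type.isInstance(value)) {
            throw new IllegalStateException(name + " is not a " + type.getSimpleName());
        }
        return type.cast(value);
    }
}
```

With a mismatched `tokens` value, `id()` still works, while `tokens()` and `validate()` throw. Lazy checks keep code working when a property that it never reads changes shape.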

## HTTP client customization

### Proxy configuration

By default, the client uses the JVM’s proxy settings, such as `-Dhttps.proxyHost`. To set a proxy in your code, pass `proxy()` a `Proxy` object with the proxy’s hostname and port:

```java
import com.anthropic.client.AnthropicClient;
import com.anthropic.client.okhttp.AnthropicOkHttpClient;
import java.net.InetSocketAddress;
import java.net.Proxy;

AnthropicClient client = AnthropicOkHttpClient.builder()
    .fromEnv()
    .proxy(new Proxy(Proxy.Type.HTTP, new InetSocketAddress("proxy.example.com", 8080)))
    .build();
```

`Proxy.Type.HTTP` also carries HTTPS requests. If the proxy needs a password, call `proxyAuthenticator()` on the builder too.
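
If you rely on the JVM’s settings instead, it can help to check which proxy the JVM selects for a URL. The following minimal sketch uses only the JDK and assumes that the client follows the default `ProxySelector`. `ProxyCheck` is a hypothetical helper.

```java
import java.net.Proxy;
import java.net.ProxySelector;
import java.net.URI;

// Hypothetical helper for inspecting the JVM's proxy settings
final class ProxyCheck {
    // Sets the same properties as -Dhttps.proxyHost and -Dhttps.proxyPort
    static void useHttpsProxy(String host, int port) {
        System.setProperty("https.proxyHost", host);
        System.setProperty("https.proxyPort", Integer.toString(port));
    }

    // Returns the first proxy the JVM would use, or a direct connection if none applies
    static Proxy proxyFor(String url) {
        return ProxySelector.getDefault().select(URI.create(url)).get(0);
    }
}
```

System properties apply to the whole JVM, whereas `proxy()` affects only the client that you build with it.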

### HTTPS / SSL configuration

<Note>
  Most applications should use the system defaults instead of calling these methods. The defaults include optimizations that you can lose if you replace the implementations.
</Note>

```java
import com.anthropic.client.AnthropicClient;
import com.anthropic.client.okhttp.AnthropicOkHttpClient;

// The `your...` values are placeholders for objects that you create
AnthropicClient client = AnthropicOkHttpClient.builder()
    .fromEnv()
    .sslSocketFactory(yourSSLSocketFactory)
    .trustManager(yourTrustManager)
    .hostnameVerifier(yourHostnameVerifier)
    .build();
```
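
The following minimal sketch shows one way to create a matching socket factory and trust manager from a `KeyStore`, using only the JDK. `TlsConfig` is a hypothetical helper, and it assumes that `trustManager()` accepts an `X509TrustManager`.

```java
import java.security.GeneralSecurityException;
import java.security.KeyStore;
import javax.net.ssl.SSLContext;
import javax.net.ssl.SSLSocketFactory;
import javax.net.ssl.TrustManager;
import javax.net.ssl.TrustManagerFactory;
import javax.net.ssl.X509TrustManager;

// Hypothetical holder for a socket factory and the trust manager it was built with
final class TlsConfig {
    final X509TrustManager trustManager;
    final SSLSocketFactory socketFactory;

    // Pass a loaded trust store, or null to use the JVM's default trust store
    TlsConfig(KeyStore trustStore) throws GeneralSecurityException {
        TrustManagerFactory factory =
            TrustManagerFactory.getInstance(TrustManagerFactory.getDefaultAlgorithm());
        factory.init(trustStore);
        this.trustManager = findX509(factory.getTrustManagers());

        // No client certificates (first null) and the default random source (last null)
        SSLContext context = SSLContext.getInstance("TLS");
        context.init(null, new TrustManager[] {trustManager}, null);
        this.socketFactory = context.getSocketFactory();
    }

    private static X509TrustManager findX509(TrustManager[] managers) {
        for (TrustManager manager : managers) {
            if (manager instanceof X509TrustManager) {
                return (X509TrustManager) manager;
            }
        }
        throw new IllegalStateException("No X509TrustManager available");
    }
}
```

You could then pass `socketFactory` as `yourSSLSocketFactory` and `trustManager` as `yourTrustManager`. Building both from one trust store keeps them consistent.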

### Custom HTTP client

Apart from the add-ons, the SDK consists of three artifacts:

* `anthropic-java-core` - Contains core SDK logic and does not depend on OkHttp. Exposes `AnthropicClient`, `AnthropicClientAsync`, and their implementation classes, all of which can work with any HTTP client.
* `anthropic-java-client-okhttp` - Depends on OkHttp. Exposes `AnthropicOkHttpClient` and `AnthropicOkHttpClientAsync`.
* `anthropic-java` - Depends on and exposes the APIs of both `anthropic-java-core` and `anthropic-java-client-okhttp`. Does not have its own logic.

This structure lets you replace the SDK’s default HTTP client without pulling in unnecessary dependencies.

#### Customized OkHttpClient

<Tip>
  Try the available [network options](https://platform.claude.com/docs/en/cli-sdks-libraries/sdks/java#retries) before replacing the default client.
</Tip>

To use a customized `OkHttpClient`:

1. Replace your `anthropic-java` dependency with `anthropic-java-core`.
2. Copy `anthropic-java-client-okhttp`’s `OkHttpClient` class into your code and customize it.
3. Construct `AnthropicClientImpl` or `AnthropicClientAsyncImpl` using your customized client.

#### Completely custom HTTP client

To use a completely custom HTTP client:

1. Replace your `anthropic-java` dependency with `anthropic-java-core`.
2. Write a class that implements the `HttpClient` interface.
3. Construct `AnthropicClientImpl` or `AnthropicClientAsyncImpl` using your new client class.

## Platform integrations

<Note>
  For detailed platform setup guides with code examples, see:

  * [Amazon Bedrock (`bedrock-mantle`)](https://platform.claude.com/docs/en/build-with-claude/claude-in-amazon-bedrock)
  * [Amazon Bedrock (`bedrock-runtime`)](https://platform.claude.com/docs/en/build-with-claude/claude-on-amazon-bedrock-legacy)
  * [Claude Platform on AWS](https://platform.claude.com/docs/en/build-with-claude/claude-platform-on-aws)
  * [Claude Models on Google Cloud (Google managed)](https://platform.claude.com/docs/en/build-with-claude/claude-models-on-google-cloud/google-managed)
  * [Microsoft Foundry](https://platform.claude.com/docs/en/build-with-claude/claude-in-microsoft-foundry)

  See also [Claude Models on Google Cloud (Anthropic managed)](https://platform.claude.com/docs/en/build-with-claude/claude-models-on-google-cloud/anthropic-managed).
</Note>

The Java SDK supports the following platforms through separate dependencies that provide platform-specific `Backend` implementations:

* **Claude Models on Google Cloud (Google managed):** `com.anthropic:anthropic-java-vertex`: Use `VertexBackend.builder()` or `VertexBackend.fromEnv()`. `fromEnv()` reads `CLOUD_ML_REGION` and `ANTHROPIC_VERTEX_PROJECT_ID` and uses Application Default Credentials.
* **Bedrock:** `com.anthropic:anthropic-java-bedrock`: Use `BedrockMantleBackend.fromEnv()` or `BedrockMantleBackend.builder()` for the `bedrock-mantle` endpoint, or `BedrockBackend.fromEnv()` or `BedrockBackend.builder()` for the `InvokeModel` API on the `bedrock-runtime` endpoint.
* **Claude Platform on AWS:** `com.anthropic:anthropic-java-aws`: Use `AwsBackend.fromEnv()` (reads `ANTHROPIC_AWS_WORKSPACE_ID` and the AWS default region/credential chain) or `AwsBackend.builder()`. Available in beta.
* **Foundry:** `com.anthropic:anthropic-java-foundry`: Use `FoundryBackend.fromEnv()` or `FoundryBackend.builder()`.

The Java SDK also supports Claude Models on Google Cloud (Anthropic managed) through `GoogleCloudBackend`, from the `com.anthropic:anthropic-java-google-cloud` dependency. This backend is in beta. Create it with `GoogleCloudBackend.builder()` or `GoogleCloudBackend.fromEnv()`. `fromEnv()` reads `ANTHROPIC_GOOGLE_CLOUD_WORKSPACE_ID`, `ANTHROPIC_GOOGLE_CLOUD_PROJECT`, and Google Application Default Credentials. See [Project, location, and workspace resolution](https://platform.claude.com/docs/en/build-with-claude/claude-models-on-google-cloud/anthropic-managed#project-location-and-workspace-resolution).

Install each platform artifact alongside the base `anthropic-java` dependency, as shown in [Add-ons](https://platform.claude.com/docs/en/cli-sdks-libraries/sdks/java#add-ons). Then pass the `Backend` implementation to `.backend()` on `AnthropicOkHttpClient.builder()`.
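
The following configuration sketch wires in `VertexBackend`. It assumes that `anthropic-java-vertex` is installed and that the class is in the `com.anthropic.vertex.backends` package. The other backends should follow the same pattern.

```java
import com.anthropic.client.AnthropicClient;
import com.anthropic.client.okhttp.AnthropicOkHttpClient;
import com.anthropic.vertex.backends.VertexBackend; // Assumed package

// Reads CLOUD_ML_REGION and ANTHROPIC_VERTEX_PROJECT_ID,
// and uses Application Default Credentials
AnthropicClient client = AnthropicOkHttpClient.builder()
    .backend(VertexBackend.fromEnv())
    .build();
```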

## Advanced usage

### Raw response access

To access HTTP headers, status codes, and the raw response body, prefix any HTTP method call with `withRawResponse()`:

```java
import com.anthropic.client.AnthropicClient;
import com.anthropic.client.okhttp.AnthropicOkHttpClient;
import com.anthropic.core.http.Headers;
import com.anthropic.core.http.HttpResponseFor;
import com.anthropic.models.messages.Message;
import com.anthropic.models.messages.MessageCreateParams;
import com.anthropic.models.messages.Model;

AnthropicClient client = AnthropicOkHttpClient.fromEnv();

MessageCreateParams params = MessageCreateParams.builder()
    .maxTokens(1024L)
    .addUserMessage("Hello, Claude")
    .model(Model.CLAUDE_OPUS_5_6)
    .build();

HttpResponseFor<Message> message = client.messages().withRawResponse().create(params);

int statusCode = message.statusCode();

Headers headers = message.headers();
```

You can still deserialize the response into an instance of a Java class if needed:

```java
import com.anthropic.models.messages.Message;

Message parsedMessage = message.parse();
```

### Logging

Enable logging by setting the `ANTHROPIC_LOG` environment variable to `info`:

```bash
export ANTHROPIC_LOG=info
```

Or to `debug` for more verbose logging:

```bash
export ANTHROPIC_LOG=debug
```

<Accordion title="Jackson compatibility">
  The SDK depends on Jackson for JSON serialization/deserialization. It is compatible with version 2.13.4 or higher, but depends on version 2.19.4 by default.

  The SDK throws an exception if it detects an incompatible Jackson version at runtime (for example, if the default version was overridden in your Maven or Gradle config).

  If the SDK throws this exception but you’re certain that the version is compatible, disable the version check with `checkJacksonVersionCompatibility` on the `AnthropicOkHttpClient` or `AnthropicOkHttpClientAsync` builder.
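
  A minimal configuration sketch, assuming that the setting is a builder method that takes a `boolean`:

  ```java
  import com.anthropic.client.AnthropicClient;
  import com.anthropic.client.okhttp.AnthropicOkHttpClient;

  AnthropicClient client = AnthropicOkHttpClient.builder()
      .fromEnv()
      // Assumed signature: false skips the runtime Jackson version check
      .checkJacksonVersionCompatibility(false)
      .build();
  ```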

  <Warning>
    There is no guarantee that the SDK works correctly when the Jackson version check is disabled.
  </Warning>

  Bugs in older Jackson versions can also affect the SDK. The SDK doesn’t work around all of them, so upgrade Jackson if you run into one.
</Accordion>

<Accordion title="ProGuard/R8 configuration">
  Although the SDK uses reflection, it is still usable with ProGuard and R8 because `anthropic-java-core` is published with a configuration file containing keep rules.

  ProGuard and R8 should automatically detect and use the published rules, but you can also manually copy the keep rules if necessary.
</Accordion>

### OpenTelemetry tracing

When your application registers an OpenTelemetry tracer provider, the SDK emits a span for each request that it sends. To send the spans to your observability platform, see [Set up OpenTelemetry with the Anthropic SDK](https://platform.claude.com/docs/en/manage-claude/opentelemetry/sdk).

### Undocumented API functionality

The SDK is typed for convenient use of the documented API. It also lets you work with parts of the API that are undocumented or that the SDK doesn’t support yet.

#### Undocumented request parameters

To set undocumented request parameters, use the `putAdditionalHeader()`, `putAdditionalQueryParam()`, or `putAdditionalBodyProperty()` method as described in [Undocumented parameters](https://platform.claude.com/docs/en/cli-sdks-libraries/sdks/java#undocumented-parameters).

#### Undocumented response properties

To access undocumented response properties, use the `_additionalProperties()` method as described in [Response properties](https://platform.claude.com/docs/en/cli-sdks-libraries/sdks/java#response-properties).

#### New or unreleased enum values

Enum-like classes in the SDK, such as `Model` and `AnthropicBeta`, are not closed Java `enum` types. Each one provides an `of(String)` factory method that accepts any string, so you can use values that have not been added to the SDK yet, such as a model or beta header released after your SDK version:

```java
import com.anthropic.models.beta.AnthropicBeta;
import com.anthropic.models.messages.Model;

Model model = Model.of("some-new-model");
AnthropicBeta beta = AnthropicBeta.of("some-new-beta-2026-01-01");
```

Builder methods that take these types often also provide a `String` overload that calls `of(...)` for you:

```java
import com.anthropic.models.messages.MessageCreateParams;

MessageCreateParams params = MessageCreateParams.builder()
    .model("some-new-model") // same as .model(Model.of("some-new-model"))
    .maxTokens(1024L)
    .addUserMessage("Hello, Claude")
    .build();
```

Prefer the well-typed constants (for example, `Model.CLAUDE_OPUS_5`) so you get auto-complete and deprecation warnings. The `String` overloads and `of(...)` are primarily for setting the field to an undocumented or not yet supported value while waiting for an SDK release that includes it.
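
The following minimal sketch contrasts a closed `enum` with an open, enum-like class. `ClosedTier` and `OpenTier` are hypothetical types that illustrate the pattern, not the SDK’s implementation.

```java
import java.util.Objects;

// Hypothetical closed enum: valueOf() throws for any name that isn't listed
enum ClosedTier {
    STANDARD,
    PRIORITY
}

// Hypothetical open type: constants for known values, of() for any string
final class OpenTier {
    static final OpenTier STANDARD = of("STANDARD");
    static final OpenTier PRIORITY = of("PRIORITY");

    private final String value;

    private OpenTier(String value) {
        this.value = Objects.requireNonNull(value);
    }

    static OpenTier of(String value) {
        return new OpenTier(value);
    }

    // Compares by string value, so of("STANDARD") equals the STANDARD constant
    @Override
    public boolean equals(Object other) {
        return other instanceof OpenTier && value.equals(((OpenTier) other).value);
    }

    @Override
    public int hashCode() {
        return value.hashCode();
    }

    @Override
    public String toString() {
        return value;
    }
}
```

`ClosedTier.valueOf("NEW")` throws an `IllegalArgumentException`, while `OpenTier.of("NEW")` returns a usable value. Because `of()` creates a new instance in this sketch, compare values with `equals()` rather than `==`.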

## Beta features

Beta features are made available before general release to gather early feedback and test new functionality. You can check the availability of all of Claude’s capabilities and tools in the [Features overview](https://platform.claude.com/docs/en/build-with-claude/overview).

You can access most beta API features through the `beta()` method on the client. To enable a particular beta feature, add the appropriate [beta header](https://platform.claude.com/docs/en/api/beta-headers) with `.addBeta()` when building the message parameters.

For example, to enable [context editing](https://platform.claude.com/docs/en/build-with-claude/context-editing):

```java
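import com.anthropic.client.AnthropicClient;
import com.anthropic.client.okhttp.AnthropicOkHttpClient;
import com.anthropic.models.beta.AnthropicBeta;
import com.anthropic.models.beta.messages.BetaMessage;
import com.anthropic.models.beta.messages.MessageCreateParams;
import com.anthropic.models.messages.Model;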
// ...
void main() {
    AnthropicClient client = AnthropicOkHttpClient.fromEnv();

    BetaMessage message = client.beta().messages().create(
        MessageCreateParams.builder()
            .model(Model.CLAUDE_OPUS_5_6)
            .maxTokens(1024L)
            .addBeta(AnthropicBeta.CONTEXT_MANAGEMENT_2025_06_27)
            .addUserMessage("Hello, Claude")
            .build());
}
```

## Frequently asked questions

<AccordionGroup>
  <Accordion title="Why doesn’t the SDK use plain enum classes?">
    Java `enum` classes are not trivially forward compatible. Using them in the SDK could cause runtime exceptions if the API is updated to respond with a new enum value.

    Because the SDK’s enum-like classes are open, you can also construct them with any string value through their `of(String)` factory method. See [New or unreleased enum values](https://platform.claude.com/docs/en/cli-sdks-libraries/sdks/java#new-or-unreleased-enum-values) if you need to use a value that isn’t in your SDK version yet.
  </Accordion>

  <Accordion title="Why are fields represented using JsonField<T> instead of just plain T?">
    Using `JsonField<T>` enables a few features:

    * Allowing usage of undocumented API functionality
    * Lazily validating the API response against the expected shape
    * Representing absent versus explicitly null values
  </Accordion>

  <Accordion title="Why doesn’t the SDK use data classes?">
    Adding a field to a data class is not backward compatible. Avoiding data classes lets the SDK add fields without introducing a breaking change each time.
  </Accordion>

  <Accordion title="Why doesn’t the SDK use checked exceptions?">
    Checked exceptions are widely considered a mistake in the Java programming language. In fact, they were omitted from Kotlin for this reason.

    Checked exceptions:

    * Are verbose to handle
    * Encourage error handling at the wrong level of abstraction, where nothing can be done about the error
    * Are tedious to propagate because of the function coloring problem
    * Don’t work well with lambdas (also because of the function coloring problem)
  </Accordion>
</AccordionGroup>
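
The friction between checked exceptions and lambdas shows up in the JDK itself. In the following minimal sketch, `new URI(String)` declares a checked exception and `URI.create(String)` doesn’t. `UriParsing` is a hypothetical helper for illustration.

```java
import java.net.URI;
import java.net.URISyntaxException;
import java.util.List;
import java.util.stream.Collectors;

// Hypothetical helper that parses the same input in two ways
final class UriParsing {
    // Function.apply() can't declare checked exceptions, so the lambda must catch and rethrow
    static List<URI> withChecked(List<String> inputs) {
        return inputs.stream()
            .map(input -> {
                try {
                    return new URI(input);
                } catch (URISyntaxException e) {
                    throw new IllegalArgumentException(e);
                }
            })
            .collect(Collectors.toList());
    }

    // URI.create() throws an unchecked IllegalArgumentException, so a method reference works
    static List<URI> withUnchecked(List<String> inputs) {
        return inputs.stream().map(URI::create).collect(Collectors.toList());
    }
}
```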

## Semantic versioning

This package generally follows [SemVer](https://semver.org/spec/v2.0.0.html) conventions, though certain backward-incompatible changes may be released as minor versions:

1. Changes to library internals that are technically public but not intended or documented for external use.
2. Changes that aren’t expected to impact the vast majority of users in practice.

Every request to the Claude API uses an API version. With this SDK, your requests use the API version that was current when your SDK’s major version was released, so you move to a new API version by upgrading to a new major version. Version 3.0.0 is the first to use `2026-10-21`. See [Migrating to API version 2026-10-21](https://platform.claude.com/docs/en/api/migration-2026-10-21#upgrade) for how to upgrade.

## Additional resources

* [GitHub repository](https://github.com/anthropics/anthropic-sdk-java)
* [Javadocs](https://javadoc.io/doc/com.anthropic/anthropic-java)
* [Java API Reference](https://platform.claude.com/docs/en/api/java)
* [Streaming messages](https://platform.claude.com/docs/en/build-with-claude/streaming)
* [Tool use with Claude](https://platform.claude.com/docs/en/agents-and-tools/tool-use/overview)