---
title: PHP SDK
url: https://platform.claude.com/docs/en/cli-sdks-libraries/sdks/php
description: Install and configure the Anthropic PHP SDK with value objects and builder patterns
---

The Anthropic PHP library provides convenient access to the Claude API from any PHP 8.1.0+ application.

<Info>
  This page covers what’s specific to the PHP SDK. To use Claude’s features, such as tools and structured outputs, see the guides in the [Features overview](https://platform.claude.com/docs/en/build-with-claude/overview). For every API method and parameter, see the [PHP API Reference](https://platform.claude.com/docs/en/api/php).
</Info>

## Installation

The SDK uses [PSR-18](https://www.php-fig.org/psr/psr-18/) for HTTP and discovers any installed PSR-18 client automatically. [Guzzle](https://docs.guzzlephp.org/) is recommended because the SDK configures it for streaming with no additional setup:

```bash
composer require "anthropic-ai/sdk" "guzzlehttp/guzzle:^7"
```

## Requirements

PHP 8.1.0 or higher.

## Usage

This library uses PHP named arguments for optional parameters. Any parameter that has a default value must be set by name.

```php
$client = new Client();

$message = $client->messages->create(
    maxTokens: 1024,
    messages: [['role' => 'user', 'content' => 'Hello, Claude']],
    model: Model::CLAUDE_OPUS_5_6,
);

$textBlock = array_find($message->content, static fn ($block): bool => $block instanceof \Anthropic\Messages\TextBlock);
echo $textBlock?->text;
```

For authentication options, including Workload Identity Federation, see [Authentication](https://platform.claude.com/docs/en/manage-claude/authentication). If your API key is a [personal or service account key](https://platform.claude.com/docs/en/manage-claude/api-keys#key-types) scoped to the organization, set the workspace ID in the `anthropic-workspace-id` request header. For this SDK’s per-request option, see [Select a workspace](https://platform.claude.com/docs/en/manage-claude/api-keys#select-a-workspace) on the Developer API keys page.
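
As a minimal sketch, you can attach that header through the `workspaceID` parameter of `create()`. The `createInWorkspace()` helper is hypothetical:

```php
<?php

use Anthropic\Client;
use Anthropic\Messages\Model;

// Hypothetical helper: sends a message in the given workspace.
function createInWorkspace(Client $client, string $workspaceId)
{
    return $client->messages->create(
        maxTokens: 1024,
        messages: [['role' => 'user', 'content' => 'Hello, Claude']],
        model: Model::CLAUDE_OPUS_5_6,
        workspaceID: $workspaceId,
    );
}
```

Call it as `createInWorkspace($client, $workspaceId)`.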

## Value objects

The recommended way to initialize a value object is its static `with` constructor and named arguments, for example `Base64ImageSource::with(data: 'U3RhaW5sZXNzIHJvY2tz', ...)`.

The SDK also provides builders, for example `(new Base64ImageSource())->withData('U3RhaW5sZXNzIHJvY2tz')`.
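
The two styles can be compared side by side in a minimal sketch. The helper functions are hypothetical, and the `Anthropic\Messages` namespace, the `mediaType` argument, and the `withMediaType()` builder are assumptions to check against the API reference:

```php
<?php

// Assumption: the class lives in the Anthropic\Messages namespace.
use Anthropic\Messages\Base64ImageSource;

// Hypothetical helper: static constructor with named arguments.
// Assumption: the media type is exposed as `mediaType`.
function pngSource(string $bytes): Base64ImageSource
{
    return Base64ImageSource::with(data: base64_encode($bytes), mediaType: 'image/png');
}

// Hypothetical helper: the same object, built one property at a time.
// Assumption: the matching builder method is `withMediaType()`.
function pngSourceFromBuilder(string $bytes): Base64ImageSource
{
    return (new Base64ImageSource())
        ->withData(base64_encode($bytes))
        ->withMediaType('image/png');
}
```

If `with` declares a field as a required parameter, PHP reports a missing argument at the call site, whereas a builder chain can leave the field unset.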

## Streaming

The SDK supports streaming responses using Server-Sent Events (SSE).

```php
use Anthropic\Client;
use Anthropic\Messages\Model;

$client = new Client();

$stream = $client->messages->createStream(
    maxTokens: 1024,
    messages: [['role' => 'user', 'content' => 'Hello, Claude']],
    model: Model::CLAUDE_OPUS_5_6,
);

foreach ($stream as $event) {
    echo $event->type . PHP_EOL;
}
```
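
To show the generated text instead of the event types, filter for text deltas. This is a minimal sketch with a hypothetical `printText()` helper. It assumes that the event objects mirror the API’s `content_block_delta` events, with `delta->type` and `delta->text` properties:

```php
<?php

// Hypothetical helper: prints each text fragment as it arrives and returns the full text.
function printText(iterable $stream): string
{
    $text = '';

    foreach ($stream as $event) {
        // Assumption: text arrives in content_block_delta events whose delta is a text_delta.
        if ($event->type === 'content_block_delta' && $event->delta->type === 'text_delta') {
            echo $event->delta->text;
            $text .= $event->delta->text;
        }
    }

    return $text;
}
```

Call it as `$text = printText($stream);` in place of the `foreach` loop.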

Streaming requires an HTTP client that returns the response body incrementally. When Guzzle is the discovered PSR-18 client, the SDK configures it for streaming automatically. With a buffering client, the `foreach` loop yields every event at once when the response completes. If you see that symptom, install Guzzle or supply a streaming-capable PSR-18 client through the `streamingTransporter` request option:

```php
use Anthropic\Client;
use Anthropic\RequestOptions;
use GuzzleHttp\Client as GuzzleClient;

$myStreamingClient = new GuzzleClient(['stream' => true]);
$client = new Client(
    requestOptions: RequestOptions::with(streamingTransporter: $myStreamingClient),
);
```

## Error handling

The SDK throws a subclass of `Anthropic\Core\Exceptions\APIException` when it can’t connect to the API or when the API returns an error response (4xx or 5xx). [SDK error types](https://platform.claude.com/docs/en/api/errors#sdk-error-types) lists the classes, and [Handle errors](https://platform.claude.com/docs/en/api/handle-errors) shows how to catch them.

To see why a connection failed or timed out, call `getPrevious()` on the `Anthropic\Core\Exceptions\APIConnectionException`. The method returns the underlying exception or `null` if there isn’t one.
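
A minimal sketch of that check follows. The `describeFailure()` helper and its message prefixes are hypothetical:

```php
<?php

use Anthropic\Core\Exceptions\APIConnectionException;
use Anthropic\Core\Exceptions\APIException;

// Hypothetical helper: turns an SDK exception into a one-line log message.
function describeFailure(APIException $e): string
{
    if ($e instanceof APIConnectionException) {
        // getPrevious() can return null, so fall back to the SDK exception itself.
        $cause = $e->getPrevious() ?? $e;

        return 'Connection failed: ' . $cause->getMessage();
    }

    return 'API error: ' . $e->getMessage();
}
```

Call it from a `catch (APIException $e)` block around the request, for example `error_log(describeFailure($e));`.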

## Retries

By default, the SDK retries certain errors up to two times (three attempts in all). It retries connection errors, timeouts, 408 Request Timeout, 409 Conflict, 429 Too Many Requests, and 5xx server errors.

If a response has an `x-should-retry` header (`true` or `false`), the SDK follows that header instead of the status code. Between attempts, the SDK waits as long as the `retry-after` header says or, without that header, uses a short exponential backoff.
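
These rules can be modeled as two small functions. This is an illustrative sketch, not the SDK’s source: the function names are hypothetical, the 0.5-second base and 8-second cap are assumed values, and only the seconds form of `retry-after` is handled:

```php
<?php

// Hypothetical model of the retry decision for a request that received a response.
function shouldRetry(int $status, ?string $shouldRetryHeader): bool
{
    // An explicit x-should-retry value takes precedence over the status code.
    if ($shouldRetryHeader === 'true' || $shouldRetryHeader === 'false') {
        return $shouldRetryHeader === 'true';
    }

    return in_array($status, [408, 409, 429], true) || ($status >= 500 && $status <= 599);
}

// Hypothetical model of the wait before a retry. $retry is 0 for the first retry.
function retryDelaySeconds(int $retry, ?string $retryAfter): float
{
    if ($retryAfter !== null && is_numeric($retryAfter)) {
        return max(0.0, (float) $retryAfter);
    }

    // Assumed values: start at 0.5 seconds, double each time, and stop growing at 8 seconds.
    return min(0.5 * 2 ** $retry, 8.0);
}
```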

Use the `maxRetries` request option to configure or disable retries:

```php
use Anthropic\Client;
use Anthropic\Messages\Model;
use Anthropic\RequestOptions;

// Configure the default for all requests:
$client = new Client(requestOptions: RequestOptions::with(maxRetries: 0));

// Or, configure per-request:
$result = $client->messages->create(
    maxTokens: 1024,
    messages: [['role' => 'user', 'content' => 'Hello, Claude']],
    model: Model::CLAUDE_OPUS_5_6,
    requestOptions: RequestOptions::with(maxRetries: 5),
);
```

## Timeouts

By default, non-streaming requests time out after 10 minutes. Use the `timeout` request option (in seconds) to configure this:

```php
use Anthropic\Client;
use Anthropic\Messages\Model;
use Anthropic\RequestOptions;

// Configure the default for all requests:
$client = new Client(requestOptions: RequestOptions::with(timeout: 20));

// Or, configure per-request:
$result = $client->messages->create(
    maxTokens: 1024,
    messages: [['role' => 'user', 'content' => 'Hello, Claude']],
    model: Model::CLAUDE_OPUS_5_6,
    requestOptions: RequestOptions::with(timeout: 60),
);
```

By default, a stream that has started fails after 5 minutes with no data. To change that limit, set the `streamIdleTimeout` request option (in seconds) in the same way.
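
For example, a per-request idle limit might look like this minimal sketch. The `streamWithIdleLimit()` helper is hypothetical, and the sketch assumes that `createStream()` accepts `requestOptions` the same way `create()` does:

```php
<?php

use Anthropic\Client;
use Anthropic\Messages\Model;
use Anthropic\RequestOptions;

// Hypothetical helper: opens a stream that fails after $seconds with no data.
function streamWithIdleLimit(Client $client, int $seconds): iterable
{
    return $client->messages->createStream(
        maxTokens: 1024,
        messages: [['role' => 'user', 'content' => 'Hello, Claude']],
        model: Model::CLAUDE_OPUS_5_6,
        // Assumption: createStream() takes requestOptions like create() does.
        requestOptions: RequestOptions::with(streamIdleTimeout: $seconds),
    );
}
```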

## Pagination

List methods in the Claude API are paginated.

This library provides auto-paginating iterators with each list response, so you do not have to request successive pages manually:

```php
use Anthropic\Client;

$client = new Client();

$page = $client->beta->messages->batches->list(limit: 20);

// Read items from the current page only:
foreach ($page->getItems() as $item) {
    echo $item->id, PHP_EOL;
}
// Read items from the current page and every later page, making additional network requests:
// ...
foreach ($page->pagingEachItem() as $item) {
    echo $item->id, PHP_EOL;
    // ...
}
```
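
Because `pagingEachItem()` walks every remaining page, you may want to stop early. This minimal sketch uses a hypothetical `firstIds()` helper:

```php
<?php

// Hypothetical helper: collects at most $max item IDs, then stops iterating.
function firstIds(iterable $items, int $max): array
{
    $ids = [];
    if ($max <= 0) {
        return $ids;
    }

    foreach ($items as $item) {
        $ids[] = $item->id;
        if (count($ids) >= $max) {
            break;
        }
    }

    return $ids;
}
```

Call it as `firstIds($page->pagingEachItem(), 50)`.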

## Advanced usage

### OpenTelemetry tracing

When your application registers an OpenTelemetry tracer provider, the SDK emits a span for each request that it sends. To send the spans to your observability platform, see [Set up OpenTelemetry with the Anthropic SDK](https://platform.claude.com/docs/en/manage-claude/opentelemetry/sdk).

### Undocumented properties

You can send undocumented parameters to any endpoint and read undocumented response properties. The following example sends an extra query parameter, body parameter, and header:

```php
<?php
// ...
use Anthropic\RequestOptions;
// ...
$message = $client->messages->create(
    maxTokens: 1024,
    messages: [['role' => 'user', 'content' => 'Hello, Claude']],
    model: 'claude-opus-5-6',
    requestOptions: RequestOptions::with(
        extraQueryParams: ['my_query_parameter' => 'value'],
        extraBodyParams: ['my_body_parameter' => 'value'],
        extraHeaders: ['my-header' => 'value'],
    ),
);
```

Write keys as the API spells them, such as `max_tokens`. If a body key or header matches a documented parameter, the result depends on the option:

* **`extraBodyParams`:** The extra value replaces the whole parameter, including any nested values.
* **`extraHeaders`:** The extra value replaces the header, even one that the SDK sets by default.
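
The `extraBodyParams` rule behaves like a shallow array replacement. This sketch models the rule in plain PHP and is not the SDK’s source; the `applyExtraBody()` helper and the sample values are hypothetical:

```php
<?php

// Hypothetical model: an extra key replaces the whole top-level value, with no deep merge.
function applyExtraBody(array $body, array $extra): array
{
    return array_replace($body, $extra);
}

// Hypothetical sample values, with keys spelled as the API spells them.
$body = [
    'max_tokens' => 1024,
    'tool_choice' => ['type' => 'auto', 'disable_parallel_tool_use' => true],
];
$merged = applyExtraBody($body, ['tool_choice' => ['type' => 'any']]);

echo json_encode($merged), PHP_EOL; // {"max_tokens":1024,"tool_choice":{"type":"any"}}
```

The nested `disable_parallel_tool_use` value is dropped, so repeat any nested values that you want to keep.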

Some headers are exceptions. For example, if the client gets its token from a CLI sign-in or Workload Identity Federation, the SDK sets `Authorization` itself. To send betas, use a beta method’s `betas` parameter instead of an `anthropic-beta` header (see [Beta headers](https://platform.claude.com/docs/en/api/beta-headers)).
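
A minimal sketch of the `betas` parameter follows. The `createWithBetas()` helper is hypothetical, and the sketch assumes that the beta `create()` method takes the same arguments as the non-beta method plus a list of beta names:

```php
<?php

use Anthropic\Client;
use Anthropic\Messages\Model;

// Hypothetical helper: opts in to betas without setting the anthropic-beta header by hand.
function createWithBetas(Client $client, array $betas): object
{
    // Assumption: the beta method mirrors messages->create() and adds `betas`.
    return $client->beta->messages->create(
        maxTokens: 1024,
        messages: [['role' => 'user', 'content' => 'Hello, Claude']],
        model: Model::CLAUDE_OPUS_5_6,
        betas: $betas,
    );
}
```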

Set each query parameter in only one place: either as a documented parameter or in `extraQueryParams`.

### Undocumented request parameters

To send an extra parameter explicitly, pass the `extraQueryParams`, `extraBodyParams`, or `extraHeaders` option to `RequestOptions::with()` when you make a request, as in the preceding `extraQueryParams` example.

### Undocumented endpoints

To call an undocumented endpoint while keeping authentication, retries, and other client features, use `$client->request()`:

```php
use Anthropic\Client;

$client = new Client();

$response = $client->request(
    method: 'post',
    path: '/undocumented/endpoint',
    query: ['dog' => 'woof'],
    headers: ['useful-header' => 'interesting-value'],
    body: ['hello' => 'world']
);
```

### Middleware

Middleware runs your code around every HTTP request the client sends. [SDK middleware](https://platform.claude.com/docs/en/cli-sdks-libraries/middleware) shows how to register a middleware and explains the order in which multiple middleware run. This section covers the details that are specific to the PHP SDK.

A middleware is a callable that takes the request and `$next`, or an instance of a class that implements `Anthropic\Middleware`, whose `handle()` method has the same signature. The `middleware` request option accepts both:

```php
use Anthropic\Client;
use Anthropic\Middleware;
use Psr\Http\Message\RequestInterface;
use Psr\Http\Message\ResponseInterface;

final class TracingMiddleware implements Middleware
{
    public function handle(RequestInterface $request, \Closure $next): ResponseInterface
    {
        return $next($request->withHeader('x-trace-id', bin2hex(random_bytes(8))));
    }
}

$client = new Client(requestOptions: ['middleware' => [new TracingMiddleware()]]);
```

`$next` runs the rest of the chain and sends the request. Call it once to forward the request, skip the call to return your own response (such as a cached one), or call it several times to send follow-up requests (such as a custom retry).
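
As a minimal sketch of calling `$next` more than once, this callable middleware repeats a `GET` request one time after a 404 response, a status that the SDK does not retry by default. The `retryNotFoundOnce()` factory and the retry policy are hypothetical:

```php
<?php

use Psr\Http\Message\RequestInterface;
use Psr\Http\Message\ResponseInterface;

// Hypothetical factory: returns a callable middleware with a custom one-time retry.
function retryNotFoundOnce(): \Closure
{
    return static function (RequestInterface $request, \Closure $next): ResponseInterface {
        $response = $next($request);

        // Hypothetical policy: repeat only GET requests, which are safe to send twice.
        if ($request->getMethod() === 'GET' && $response->getStatusCode() === 404) {
            $response = $next($request);
        }

        return $response;
    };
}
```

Register it with `new Client(requestOptions: ['middleware' => [retryNotFoundOnce()]])`.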

The SDK also passes every middleware a third argument: the request’s `Anthropic\RequestOptions`, which merges the client’s options with the options of the call. To read an option such as `fallbackState`, declare an optional third parameter, `?RequestOptions $options = null`. Treat the object as read-only, because every middleware and every retry of the request shares it. If your callable already has a third parameter with another purpose, rewrite it, because the SDK fills that parameter on every call.
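
A minimal sketch of reading the third argument follows. The `retryBudgetHeader()` factory and the `x-max-retries` header are hypothetical, and the sketch assumes that an option is readable as a public property of the same name:

```php
<?php

use Anthropic\RequestOptions;
use Psr\Http\Message\RequestInterface;
use Psr\Http\Message\ResponseInterface;

// Hypothetical factory: copies the effective retry limit into a request header.
function retryBudgetHeader(): \Closure
{
    return static function (
        RequestInterface $request,
        \Closure $next,
        ?RequestOptions $options = null,
    ): ResponseInterface {
        if ($options !== null) {
            // Assumption: maxRetries is a public property. Read it, but never assign to it.
            $request = $request->withHeader('x-max-retries', (string) $options->maxRetries);
        }

        return $next($request);
    };
}
```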

At runtime:

* **Retries:** Middleware runs once for each HTTP attempt, inside the SDK’s retry loop, so it runs again on each retry.
* **Error responses:** `$next` returns a response for every HTTP status. The SDK throws its [typed exceptions](https://platform.claude.com/docs/en/cli-sdks-libraries/sdks/php#error-handling) only after the whole chain returns, so a middleware can inspect or replace a 4xx or 5xx response.
* **Exceptions:** An exception that a middleware throws reaches your code unchanged, except in two cases. The SDK handles a PSR-18 `ClientExceptionInterface` as a connection error, which surfaces as `APIConnectionException`. It retries the attempt after an `Anthropic\Core\Exceptions\RetryableException`, and throws that exception unchanged when no retries are left.
* **Authentication:** Inside the innermost `$next`, the SDK refreshes access tokens and signs or authorizes requests to cloud platforms. A request that your middleware changes is therefore signed after the change, and again each time you call `$next`.
* **Response bodies:** A middleware that reads the response body must rewind it, or return `$response->withBody(...)` with a new body, so that the SDK can still decode it. A streaming body can’t be rewound, so pass it through unread.
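
The rules for error responses and response bodies can be combined in a minimal logging sketch. The `errorBodyLogger()` factory and its `$log` callback are hypothetical, and the sketch assumes that a streaming body reports itself as not seekable:

```php
<?php

use Psr\Http\Message\RequestInterface;
use Psr\Http\Message\ResponseInterface;

// Hypothetical factory: passes the status and body of each 4xx or 5xx response to $log.
function errorBodyLogger(callable $log): \Closure
{
    return static function (RequestInterface $request, \Closure $next) use ($log): ResponseInterface {
        $response = $next($request);
        $body = $response->getBody();

        // Assumption: streaming bodies are not seekable, so they pass through unread.
        if ($response->getStatusCode() >= 400 && $body->isSeekable()) {
            $log($response->getStatusCode(), (string) $body);

            // Rewind so that the SDK can still decode the body.
            $body->rewind();
        }

        return $response;
    };
}
```

Because middleware runs once for each attempt, a request that is retried logs each failed attempt separately.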

## Platform integrations

<Note>
  For detailed platform setup guides with code examples, see:

  * [Amazon Bedrock (`bedrock-mantle`)](https://platform.claude.com/docs/en/build-with-claude/claude-in-amazon-bedrock)
  * [Amazon Bedrock (`bedrock-runtime`)](https://platform.claude.com/docs/en/build-with-claude/claude-on-amazon-bedrock-legacy)
  * [Claude Platform on AWS](https://platform.claude.com/docs/en/build-with-claude/claude-platform-on-aws)
  * [Claude Models on Google Cloud (Google managed)](https://platform.claude.com/docs/en/build-with-claude/claude-models-on-google-cloud/google-managed)
  * [Microsoft Foundry](https://platform.claude.com/docs/en/build-with-claude/claude-in-microsoft-foundry)

  See also [Claude Models on Google Cloud (Anthropic managed)](https://platform.claude.com/docs/en/build-with-claude/claude-models-on-google-cloud/anthropic-managed).
</Note>

The PHP SDK supports the following platforms:

* **Claude Models on Google Cloud (Google managed):** `Anthropic\Vertex\Client`. Use `::fromEnvironment()`.
* **Amazon Bedrock (`bedrock-mantle`):** `Anthropic\Bedrock\MantleClient`. Use `new MantleClient(awsRegion: ...)`.
* **Amazon Bedrock (`bedrock-runtime`):** `Anthropic\Bedrock\Client`, for the `InvokeModel` API. Use `::fromEnvironment()` or `::withCredentials()`.
* **Claude Platform on AWS:** `Anthropic\Aws\Client` (requires `aws/aws-sdk-php` as a soft dependency). Use `new Anthropic\Aws\Client(workspaceId: ...)` or set `ANTHROPIC_AWS_WORKSPACE_ID`. Available in beta.
* **Microsoft Foundry:** `Anthropic\Foundry\Client`. Use `::withCredentials()`.

The PHP SDK also supports Claude Models on Google Cloud (Anthropic managed) through `Anthropic\GoogleCloud\Client`. This client is in beta and requires `google/auth` as a soft dependency. Use `new Anthropic\GoogleCloud\Client(workspaceId: ...)` or set the `ANTHROPIC_GOOGLE_CLOUD_WORKSPACE_ID` environment variable. See [Project, location, and workspace resolution](https://platform.claude.com/docs/en/build-with-claude/claude-models-on-google-cloud/anthropic-managed#project-location-and-workspace-resolution).
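
Several platform classes share the short name `Client`, so import aliases help when one application targets more than one platform. This minimal sketch covers the three clients that are created with a constructor. The `platformClient()` helper and its platform keys are hypothetical:

```php
<?php

use Anthropic\Aws\Client as AwsClient;
use Anthropic\Bedrock\MantleClient;
use Anthropic\GoogleCloud\Client as GoogleCloudClient;

// Hypothetical helper: $setting is an AWS region for Bedrock and a workspace ID otherwise.
function platformClient(string $platform, string $setting): object
{
    return match ($platform) {
        'bedrock-mantle' => new MantleClient(awsRegion: $setting),
        'aws' => new AwsClient(workspaceId: $setting),
        'google-cloud' => new GoogleCloudClient(workspaceId: $setting),
        default => throw new \InvalidArgumentException("Unknown platform: $platform"),
    };
}
```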

## Semantic versioning

This package follows [SemVer](https://semver.org/spec/v2.0.0.html) conventions.

This package considers improvements to the (non-runtime) PHPDoc type definitions to be non-breaking changes.

Every request to the Claude API uses an API version. With this SDK, your requests use the API version that was current when your SDK’s major version was released, so you move to a new API version by upgrading to a new major version. Version 1.0.0 is the first to use `2026-10-21`. See [Migrating to API version 2026-10-21](https://platform.claude.com/docs/en/api/migration-2026-10-21#upgrade) for how to upgrade.

## Additional resources

* [GitHub repository](https://github.com/anthropics/anthropic-sdk-php)
* [Packagist](https://packagist.org/packages/anthropic-ai/sdk)
* [PHP API Reference](https://platform.claude.com/docs/en/api/php)
* [Streaming Messages](https://platform.claude.com/docs/en/build-with-claude/streaming)