---
title: Python SDK
url: https://platform.claude.com/docs/en/cli-sdks-libraries/sdks/python
description: Install and configure the Anthropic Python SDK with sync and async client support
---

The Anthropic Python SDK provides convenient access to the Claude API from Python applications. It supports both synchronous and asynchronous operations, streaming, and integrations with Amazon Bedrock, Claude Platform on AWS, Claude Models on Google Cloud (Anthropic managed), Claude Models on Google Cloud (Google managed), and Microsoft Foundry.

<Info>
  This page covers what’s specific to the Python SDK. To use Claude’s features, such as tools and structured outputs, see the guides in the [Features overview](https://platform.claude.com/docs/en/build-with-claude/overview). For every API method and parameter, see the [Python API Reference](https://platform.claude.com/docs/en/api/python).
</Info>

## Installation

```bash
pip install anthropic
```

For platform-specific integrations or improved async performance, install with extras:

```bash
# For Amazon Bedrock support
pip install "anthropic[bedrock]"

# For Claude Models on Google Cloud (Google managed) support
pip install "anthropic[vertex]"

# For Claude Platform on AWS support
pip install "anthropic[aws]"

# Microsoft Foundry support is included in the base package

# For improved async performance with aiohttp
pip install "anthropic[aiohttp]"
```

To use Claude Models on Google Cloud (Anthropic managed), run `pip install "anthropic[google_cloud]"`.

## Requirements

Python 3.10 or later is required. If you are upgrading from a 0.x release of the SDK, see the [v1 migration guide](https://github.com/anthropics/anthropic-sdk-python/blob/main/MIGRATION.md) for the list of breaking changes.

## Usage

```python
import os
from anthropic import Anthropic

client = Anthropic(
    # This is the default and can be omitted
    api_key=os.environ.get("ANTHROPIC_API_KEY"),
)

message = client.messages.create(
    max_tokens=1024,
    messages=[
        {
            "role": "user",
            "content": "Hello, Claude",
        }
    ],
    model="claude-opus-5-6",
)

for block in message.content:
    if block.type == "text":
        print(block.text)
```

<Tip>
  Consider using [python-dotenv](https://pypi.org/project/python-dotenv/) to add `ANTHROPIC_API_KEY="my-anthropic-api-key"` to your `.env` file so that your API key isn’t stored in source control.
</Tip>

For authentication options, including Workload Identity Federation, see [Authentication](https://platform.claude.com/docs/en/manage-claude/authentication). If your API key is a [personal or service account key](https://platform.claude.com/docs/en/manage-claude/api-keys#key-types) scoped to the organization, set the workspace ID in the `anthropic-workspace-id` request header. For this SDK’s per-request option, see [Select a workspace](https://platform.claude.com/docs/en/manage-claude/api-keys#select-a-workspace) on the Developer API keys page.
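The following is a minimal sketch of sending that header yourself with the generic `extra_headers` request option. The `ask_in_workspace` helper and its parameters are hypothetical names for illustration.

```python
from typing import TYPE_CHECKING

if TYPE_CHECKING:
    from anthropic import Anthropic
    from anthropic.types import Message


# Hypothetical helper, not part of the SDK
def ask_in_workspace(client: "Anthropic", workspace_id: str, prompt: str) -> "Message":
    """Send one message and select the workspace with a request header."""
    return client.messages.create(
        max_tokens=1024,
        messages=[{"role": "user", "content": prompt}],
        model="claude-opus-5-6",
        extra_headers={"anthropic-workspace-id": workspace_id},
    )
```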

## Async usage

```python
import os
import asyncio
from anthropic import AsyncAnthropic

client = AsyncAnthropic(
    api_key=os.environ.get("ANTHROPIC_API_KEY"),
)


async def main() -> None:
    message = await client.messages.create(
        max_tokens=1024,
        messages=[
            {
                "role": "user",
                "content": "Hello, Claude",
            }
        ],
        model="claude-opus-5-6",
    )
    print(message.content)


asyncio.run(main())
```

### Using aiohttp for better concurrency

For improved async performance, you can use the `aiohttp` HTTP backend instead of the default `httpx2`:

```python
import os
import asyncio
from anthropic import AsyncAnthropic, DefaultAioHttpClient


async def main() -> None:
    async with AsyncAnthropic(
        api_key=os.environ.get("ANTHROPIC_API_KEY"),
        http_client=DefaultAioHttpClient(),
    ) as client:
        message = await client.messages.create(
            max_tokens=1024,
            messages=[
                {
                    "role": "user",
                    "content": "Hello, Claude",
                }
            ],
            model="claude-opus-5-6",
        )
        print(message.content)


asyncio.run(main())
```

## Streaming responses

The SDK supports streaming responses with Server-Sent Events (SSE).

```python
from anthropic import Anthropic

client = Anthropic()

stream = client.messages.create(
    max_tokens=1024,
    messages=[
        {
            "role": "user",
            "content": "Hello, Claude",
        }
    ],
    model="claude-opus-5-6",
    stream=True,
)
for event in stream:
    print(event.type)
```

The async client takes the same parameters. Await the request, then iterate over the events with `async for`:

```python
import asyncio
from anthropic import AsyncAnthropic

client = AsyncAnthropic()


async def main() -> None:
    stream = await client.messages.create(
        max_tokens=1024,
        messages=[
            {
                "role": "user",
                "content": "Hello, Claude",
            }
        ],
        model="claude-opus-5-6",
        stream=True,
    )
    async for event in stream:
        print(event.type)


asyncio.run(main())
```

### Streaming helpers

The SDK also provides streaming helpers that work as context managers and give you access to the accumulated text and the final message:

```python
import asyncio
from anthropic import AsyncAnthropic

client = AsyncAnthropic()


async def main() -> None:
    async with client.messages.stream(
        max_tokens=1024,
        messages=[
            {
                "role": "user",
                "content": "Say hello there!",
            }
        ],
        model="claude-opus-5-6",
    ) as stream:
        async for text in stream.text_stream:
            print(text, end="", flush=True)
        print()

        message = await stream.get_final_message()
        print(message.to_json())


asyncio.run(main())
```

Streaming with `client.messages.stream(...)` accumulates the response for you and exposes SDK-specific events.

Alternatively, use `client.messages.create(..., stream=True)`, which returns only an iterable of the events in the stream. It uses less memory because it doesn’t build up a final message object for you.
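With raw events, any accumulation is up to you. The following minimal sketch keeps only the text and discards everything else. It assumes that text arrives in `content_block_delta` events whose `delta.type` is `text_delta`, and `collect_text` is a hypothetical helper name.

```python
from collections.abc import Iterable
from typing import Any


# Hypothetical helper, not part of the SDK
def collect_text(events: Iterable[Any]) -> str:
    """Join the text fragments from a raw event stream."""
    parts: list[str] = []
    for event in events:
        # Assumption: text fragments arrive as `text_delta` deltas
        if event.type == "content_block_delta" and event.delta.type == "text_delta":
            parts.append(event.delta.text)
    return "".join(parts)
```

Pass it the stream that `client.messages.create(..., stream=True)` returns. If you also need tool calls or usage, `client.messages.stream(...)` is likely the simpler choice.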

## Token counting

You can see the exact usage for a given request through the `usage` response property:

```python
message = client.messages.create(...)
print(message.usage)
# Usage(input_tokens=25, output_tokens=13)
```

You can also count tokens before making a request:

```python
from anthropic import Anthropic

client = Anthropic()

count = client.messages.count_tokens(
    model="claude-opus-5-6",
    messages=[{"role": "user", "content": "Hello, world"}],
)
print(count.input_tokens)  # 10
```

## Tool use

The SDK supports tool use, also known as function calling. For more details, see [Tool use with Claude](https://platform.claude.com/docs/en/agents-and-tools/tool-use/overview).

### Tool helpers

The SDK provides helpers for defining and running tools as plain Python functions. The `@beta_tool` decorator generates the tool schema from the function signature and docstring:

```python
import json
from anthropic import Anthropic, beta_tool

client = Anthropic()


@beta_tool
def get_weather(location: str) -> str:
    """Get the weather for a given location.

    Args:
        location: The city and state, for example, San Francisco, CA
    Returns:
        A JSON-encoded string with the location, temperature, and weather condition.
    """
    return json.dumps(
        {
            "location": location,
            "temperature": "68°F",
            "condition": "Sunny",
        }
    )


# Use the tool_runner to automatically handle tool calls
runner = client.beta.messages.tool_runner(
    max_tokens=1024,
    model="claude-opus-5-6",
    tools=[get_weather],
    messages=[
        {"role": "user", "content": "What is the weather in SF?"},
    ],
)
for message in runner:
    print(message)
```

On every iteration, the runner sends an API request. If the response includes a call to one of the given tools, the runner calls the tool and returns the result to the model in the next iteration.
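To show what the runner saves you from writing, here is a simplified hand-written version of that loop. It’s a sketch of the idea, not the SDK’s implementation. The `run_tool_loop` function, the `handlers` mapping from tool name to Python function, and the `max_turns` limit are hypothetical.

```python
from collections.abc import Callable
from typing import Any


# Hypothetical helper: `handlers` and `max_turns` are not SDK parameters
def run_tool_loop(
    client: Any,
    tools: list[dict[str, Any]],
    handlers: dict[str, Callable[..., str]],
    messages: list[dict[str, Any]],
    max_turns: int = 10,
) -> Any:
    """Call the API until a response contains no tool calls, then return it."""
    history = list(messages)
    for _ in range(max_turns):
        message = client.messages.create(
            max_tokens=1024,
            model="claude-opus-5-6",
            tools=tools,
            messages=history,
        )
        calls = [block for block in message.content if block.type == "tool_use"]
        if not calls:
            return message

        # Keep the model's turn, then answer each call by its ID
        history.append({"role": "assistant", "content": message.content})
        results = [
            {
                "type": "tool_result",
                "tool_use_id": call.id,
                "content": handlers[call.name](**call.input),
            }
            for call in calls
        ]
        history.append({"role": "user", "content": results})
    raise RuntimeError(f"no final answer after {max_turns} turns")
```

The turn limit stops the loop if the model keeps requesting tools. The sketch doesn’t handle exceptions that a tool raises.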

To run the browser use tool or the computer use tool with this SDK, see [Browser and computer use with the SDK toolsets](https://platform.claude.com/docs/en/agents-and-tools/tool-use/browser-use-sdk).

## Message batches

The SDK supports [Batch processing](https://platform.claude.com/docs/en/build-with-claude/batch-processing) under `client.messages.batches`.

### Creating a batch

A batch takes a list of requests. Each request has a `custom_id` identifier and the same request `params` as the standard Messages API:

```python
from anthropic import Anthropic

client = Anthropic()

client.messages.batches.create(
    requests=[
        {
            "custom_id": "my-first-request",
            "params": {
                "model": "claude-opus-5-6",
                "max_tokens": 1024,
                "messages": [{"role": "user", "content": "Hello, world"}],
            },
        },
        {
            "custom_id": "my-second-request",
            "params": {
                "model": "claude-opus-5-6",
                "max_tokens": 1024,
                "messages": [{"role": "user", "content": "Hi again, friend"}],
            },
        },
    ]
)
```

### Getting results from a batch

After a Message Batch finishes processing (`.processing_status == "ended"`), access the results with `.batches.results()`:

```python
import anthropic

client = anthropic.Anthropic()
batch_id = "batch_abc123"  # placeholder: use the ID of your batch
result_stream = client.messages.batches.results(batch_id)
for entry in result_stream:
    if entry.result.type == "succeeded":
        print(entry.result.message.content)
```
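Results are available only after processing ends, so you might poll the status first. The following minimal sketch assumes that `client.messages.batches.retrieve()` returns the batch with its current `processing_status`. The `wait_for_batch` helper and its `interval` and `max_wait` defaults are hypothetical.

```python
import time
from typing import TYPE_CHECKING

if TYPE_CHECKING:
    from anthropic import Anthropic


# Hypothetical helper; the default durations are arbitrary choices
def wait_for_batch(
    client: "Anthropic",
    batch_id: str,
    interval: float = 60.0,
    max_wait: float = 24 * 60 * 60,
) -> None:
    """Block until the batch has ended, or raise TimeoutError."""
    deadline = time.monotonic() + max_wait
    while True:
        batch = client.messages.batches.retrieve(batch_id)
        if batch.processing_status == "ended":
            return
        if time.monotonic() >= deadline:
            raise TimeoutError(f"batch {batch_id} is still processing")
        time.sleep(interval)
```

Call `wait_for_batch(client, batch_id)` before `client.messages.batches.results(batch_id)`.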

## File uploads

You can pass request parameters that correspond to file uploads in any of these forms:

* A `PathLike` object (for example, `pathlib.Path`)
* A tuple of `(filename, content, content_type)`
* A `BinaryIO` file-like object

```python
from pathlib import Path
from anthropic import Anthropic

client = Anthropic()

# Upload using a file path
client.files.upload(
    file=Path("/path/to/file"),
)

# Upload using bytes
client.files.upload(
    file=("file.txt", b"my bytes", "text/plain"),
)
```

The async client uses the same interface. If you pass it a `PathLike` instance, it reads the file contents asynchronously.
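For the third form, a `BinaryIO` object, a minimal sketch looks like this. The `upload_open_file` helper is a hypothetical name.

```python
from typing import TYPE_CHECKING, Any

if TYPE_CHECKING:
    from anthropic import Anthropic


# Hypothetical helper, not part of the SDK
def upload_open_file(client: "Anthropic", path: str) -> Any:
    """Upload a file through an open binary file object."""
    # Binary mode ("rb") makes the handle yield bytes rather than str
    with open(path, "rb") as file:
        return client.files.upload(file=file)
```

The `with` block keeps the file open for the duration of the upload and closes it afterward.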

## Handling errors

The SDK raises a subclass of `anthropic.APIError` when it can’t connect to the API or when the API returns an error response (4xx or 5xx). [SDK error types](https://platform.claude.com/docs/en/api/errors#sdk-error-types) lists the classes, and [Handle errors](https://platform.claude.com/docs/en/api/handle-errors) shows how to catch them.

Two of the classes hold more detail on a failure:

| Class | Raised when | Where the detail is |
| ----- | ----- | ----- |
| `APIConnectionError` | The SDK can’t reach the API, or the request times out (the subclass `APITimeoutError`) | `__cause__` holds the underlying exception |
| `APIStatusError` | The API returns an error response | `status_code` holds the status, and `response` holds the raw `httpx2.Response` with its headers |
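The following minimal sketch turns those attributes into a one-line log message. The `describe_failure` helper is hypothetical, and it assumes that an error with a `status_code` attribute also has a `response`.

```python
# Hypothetical helper, not part of the SDK
def describe_failure(exc: Exception) -> str:
    """Summarize an SDK error from the attributes that hold its detail."""
    status = getattr(exc, "status_code", None)
    if status is not None:
        # The API answered: report the status and the request ID header.
        # Assumption: an error with `status_code` also has `response`.
        request_id = getattr(exc, "response").headers.get("request-id")
        return f"API returned {status} (request-id: {request_id})"
    # No response: report the underlying exception instead
    return f"{type(exc).__name__} caused by {exc.__cause__!r}"
```

Call it from an `except anthropic.APIError as exc:` block, for example, `print(describe_failure(exc))`.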

## Request IDs

Most methods, such as `client.messages.create()`, return an object with a `_request_id` property. The SDK sets it from the `request-id` response header. Include it when you report a request to Anthropic.

```python
from anthropic import Anthropic

client = Anthropic()

message = client.messages.create(
    max_tokens=1024,
    messages=[{"role": "user", "content": "Hello, Claude"}],
    model="claude-opus-5-6",
)
print(message._request_id)  # for example, req_018EeWyXxfu5pfWkrYcMdjWG
```

Despite the `_` prefix, `_request_id` is public. Unless documented otherwise, other properties, methods, and modules with an `_` prefix are private.

Read `_request_id` on the top-level object. On a nested object or a message built from a stream, reading it raises `AttributeError`. In a `with client.messages.stream(...) as stream` block, read `stream.request_id` instead. For `stream=True`, errors, and other results, see the [Request ID](https://platform.claude.com/docs/en/api/errors#request-id) section of the API errors page.
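For the streaming helper, a minimal sketch might return the request ID together with the text. The `stream_with_request_id` name is hypothetical.

```python
from typing import TYPE_CHECKING, Optional

if TYPE_CHECKING:
    from anthropic import Anthropic


# Hypothetical helper, not part of the SDK
def stream_with_request_id(
    client: "Anthropic", prompt: str
) -> tuple[str, Optional[str]]:
    """Stream a reply and return its text along with the request ID."""
    with client.messages.stream(
        max_tokens=1024,
        messages=[{"role": "user", "content": prompt}],
        model="claude-opus-5-6",
    ) as stream:
        text = "".join(stream.text_stream)
        # Read the ID from the stream, not from the final message
        return text, stream.request_id
```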

## Retries

By default, the SDK retries certain errors up to two times (three attempts in all). It retries connection errors, timeouts, 408 Request Timeout, 409 Conflict, 429 Too Many Requests, and 5xx server errors.

If a response has an `x-should-retry` header (`true` or `false`), the SDK follows it instead of the status. Between attempts, the SDK waits as long as the `retry-after` header says, or it uses a short exponential backoff.
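These rules for error responses can be sketched as two small functions. This is an illustration of the decision order, not the SDK’s code. The function names, the 0.5-second base delay, and the 8-second cap are assumptions, and the sketch reads `retry-after` only as a number of seconds.

```python
from collections.abc import Mapping


# Hypothetical helpers; header names are assumed to be lowercase
def should_retry(status: int, headers: Mapping[str, str]) -> bool:
    """Follow `x-should-retry` when present, otherwise decide from the status."""
    override = headers.get("x-should-retry")
    if override in ("true", "false"):
        return override == "true"
    return status in (408, 409, 429) or 500 <= status < 600


def retry_delay(attempt: int, headers: Mapping[str, str]) -> float:
    """Return the wait in seconds before a retry (`attempt` starts at 0)."""
    try:
        return float(headers["retry-after"])
    except (KeyError, ValueError):
        # Assumed backoff: double from 0.5 seconds, capped at 8 seconds
        return min(0.5 * 2**attempt, 8.0)


print(should_retry(500, {"x-should-retry": "false"}))  # False
print(retry_delay(2, {}))  # 2.0
```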

Use the `max_retries` option to configure or disable retries:

```python
from anthropic import Anthropic

# Configure the default for all requests:
client = Anthropic(
    max_retries=0,  # default is 2
)

# Or, configure per-request:
client.with_options(max_retries=5).messages.create(
    max_tokens=1024,
    messages=[{"role": "user", "content": "Hello, Claude"}],
    model="claude-opus-5-6",
)
```

## Timeouts

By default, non-streaming requests time out after 10 minutes. You can configure this with a `timeout` option, which accepts a float or an `httpx2.Timeout` object:

```python
import httpx2
from anthropic import Anthropic

# Configure the default for all requests:
client = Anthropic(
    timeout=20.0,  # 20 seconds (default is 10 minutes)
)

# More granular control:
client = Anthropic(
    timeout=httpx2.Timeout(60.0, read=5.0, write=10.0, connect=2.0),
)

# Override per-request:
client.with_options(timeout=5.0).messages.create(
    max_tokens=1024,
    messages=[{"role": "user", "content": "Hello, Claude"}],
    model="claude-opus-5-6",
)
```

On timeout, the SDK raises an `APITimeoutError`.

Requests that time out are [retried twice by default](https://platform.claude.com/docs/en/cli-sdks-libraries/sdks/python#retries).

By default, a stream that has started fails after 5 minutes with no data. To change that limit, pass `timeout` to `with_options()` for the streaming request (`None` for no limit). A `timeout` set on the client also changes the limit for non-streaming requests.
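The following minimal sketch raises the limit for one streaming request and leaves the client’s other requests unchanged. The `stream_text` helper and its 15-minute default are hypothetical.

```python
from collections.abc import Iterator
from typing import TYPE_CHECKING, Optional

if TYPE_CHECKING:
    from anthropic import Anthropic


# Hypothetical helper; 900 seconds is an arbitrary choice
def stream_text(
    client: "Anthropic", prompt: str, idle_limit: Optional[float] = 900.0
) -> Iterator[str]:
    """Yield text fragments. Pass `idle_limit=None` for no limit."""
    with client.with_options(timeout=idle_limit).messages.stream(
        max_tokens=1024,
        messages=[{"role": "user", "content": prompt}],
        model="claude-opus-5-6",
    ) as stream:
        yield from stream.text_stream
```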

## Long requests

<Warning>
  Consider using the [streaming Messages API](https://platform.claude.com/docs/en/cli-sdks-libraries/sdks/python#streaming-responses) for longer-running requests.
</Warning>

Avoid setting a large `max_tokens` value without using streaming. Some networks might drop idle connections after a certain period of time, which can cause the request to fail or [time out](https://platform.claude.com/docs/en/cli-sdks-libraries/sdks/python#timeouts) without receiving a response from Anthropic.

The SDK raises a `ValueError` if a non-streaming request is expected to take longer than approximately 10 minutes. Passing `stream=True` or overriding the `timeout` option at the client or request level disables this error.
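If you want one complete message rather than incremental output, you can still stream the request and wait for the final message. In this minimal sketch, the `create_long_message` helper and the `max_tokens` value of 32,000 are hypothetical, so check the output limit of your model.

```python
from typing import TYPE_CHECKING

if TYPE_CHECKING:
    from anthropic import Anthropic
    from anthropic.types import Message


# Hypothetical helper; 32,000 is an example of a large `max_tokens` value
def create_long_message(
    client: "Anthropic", prompt: str, max_tokens: int = 32_000
) -> "Message":
    """Stream a long request and return only the assembled message."""
    with client.messages.stream(
        max_tokens=max_tokens,
        messages=[{"role": "user", "content": prompt}],
        model="claude-opus-5-6",
    ) as stream:
        # Reads the stream to the end and returns the accumulated message
        return stream.get_final_message()
```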

If a non-streaming request takes longer than the [timeout](https://platform.claude.com/docs/en/cli-sdks-libraries/sdks/python#timeouts), the client ends the connection and retries without receiving a response.

The SDK sets a [TCP socket keep-alive](https://tldp.org/HOWTO/TCP-Keepalive-HOWTO/overview.html) option to reduce the impact of idle connection timeouts on some networks. To override it, pass a custom `http_client` option to the client.

## Auto-pagination

List methods in the Claude API are paginated. You can use the `for` syntax to iterate through items across all pages:

```python
from anthropic import Anthropic

client = Anthropic()

all_batches = []
# Automatically fetches more pages as needed.
for batch in client.messages.batches.list(limit=20):
    all_batches.append(batch)
print(all_batches)
```

For async iteration:

```python
import asyncio
from anthropic import AsyncAnthropic

client = AsyncAnthropic()


async def main() -> None:
    all_batches = []
    async for batch in client.messages.batches.list(limit=20):
        all_batches.append(batch)
    print(all_batches)


asyncio.run(main())
```

Alternatively, for more granular control over pages, use the `.has_next_page()`, `.next_page_info()`, or `.get_next_page()` methods:

```python
first_page = await client.messages.batches.list(limit=20)

if first_page.has_next_page():
    print(
        f"will fetch next page using these details: {first_page.next_page_info()}"
    )
    next_page = await first_page.get_next_page()
    print(f"number of items on the next page: {len(next_page.data)}")

# Remove `await` for non-async usage.
```

Or work directly with the returned data:

```python
first_page = await client.messages.batches.list(limit=20)

print(f"next page cursor: {first_page.last_id}")
for batch in first_page.data:
    print(batch.id)

# Remove `await` for non-async usage.
```

## Default headers

The SDK automatically sends the `anthropic-version` header set to the API version for this major version of the SDK (see [Semantic versioning](https://platform.claude.com/docs/en/cli-sdks-libraries/sdks/python#semantic-versioning)).

To override it, set default headers on the client object or pass extra headers on a single request.

<Warning>
  Overriding default headers might result in incorrect types and other unexpected or undefined behavior in the SDK.
</Warning>

```python
from anthropic import Anthropic

# Set default headers for all requests on the client
client = Anthropic(
    default_headers={"anthropic-version": "My-Custom-Value"},
)

# Or override per-request
client.messages.with_raw_response.create(
    max_tokens=1024,
    messages=[{"role": "user", "content": "Hello, Claude"}],
    model="claude-opus-5-6",
    extra_headers={"anthropic-version": "My-Custom-Value"},
)
```

## Type system

### Request parameters

Nested request parameters are [TypedDicts](https://docs.python.org/3/library/typing.html#typing.TypedDict). Responses are [Pydantic models](https://docs.pydantic.dev), which also have helper methods for things such as serializing back into JSON ([Pydantic `v1`](https://docs.pydantic.dev/1.10/usage/models/), [Pydantic `v2`](https://docs.pydantic.dev/latest/concepts/serialization/)).

Typed requests and responses provide auto-complete and documentation within your editor. If you’d like to see type errors in VS Code to help catch bugs earlier, set `python.analysis.typeCheckingMode` to `basic`.

### Response models

To convert a Pydantic model to a JSON string or a dictionary, use the helper methods:

```python
message = client.messages.create(...)

# Convert to JSON string
json_str = message.to_json()

# Convert to dictionary
data = message.to_dict()
```

### Handling null versus missing fields

A documented response field is `None` both when it’s `null` and when the API didn’t return it (missing). To tell the two apart, check `model_fields_set`:

```python
from anthropic import Anthropic

client = Anthropic()

response = client.messages.create(
    model="claude-opus-5-6",
    max_tokens=1024,
    messages=[{"role": "user", "content": "Hello"}],
)
if response.stop_sequence is None:
    if "stop_sequence" not in response.model_fields_set:
        print("field was not in the response")
    else:
        print("field was null")
```

## Advanced usage

### Accessing raw response data (for example, headers)

To access the raw HTTP response, call a method through the `.with_raw_response` property of a resource or of the client. This is useful for accessing response headers or other metadata:

```python
from anthropic import Anthropic

client = Anthropic()

response = client.messages.with_raw_response.create(
    max_tokens=1024,
    messages=[{"role": "user", "content": "Hello, Claude"}],
    model="claude-opus-5-6",
)

print(response.headers.get("request-id"))
message = (
    response.parse()
)  # get the object that `messages.create()` would have returned
print(message.content)
```

These methods return an `APIResponse` object, whose `.http_response` attribute holds the `httpx2.Response`. On the async client they return an `AsyncAPIResponse`, and you must await `.parse()`, `.read()`, `.text()`, and `.json()`.
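On the async client, the same steps might look like the following minimal sketch. The `create_with_header` helper is a hypothetical name.

```python
from typing import TYPE_CHECKING, Optional

if TYPE_CHECKING:
    from anthropic import AsyncAnthropic
    from anthropic.types import Message


# Hypothetical helper, not part of the SDK
async def create_with_header(
    client: "AsyncAnthropic", prompt: str
) -> tuple[Optional[str], "Message"]:
    """Return the `request-id` header and the parsed message."""
    response = await client.messages.with_raw_response.create(
        max_tokens=1024,
        messages=[{"role": "user", "content": prompt}],
        model="claude-opus-5-6",
    )
    # Headers are a plain attribute, but `.parse()` must be awaited
    return response.headers.get("request-id"), await response.parse()
```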

### Streaming response body

To stream the response body yourself, use `.with_streaming_response` as a context manager:

```python
from anthropic import Anthropic

client = Anthropic()

with client.messages.with_streaming_response.create(
    max_tokens=1024,
    messages=[{"role": "user", "content": "Hello, Claude"}],
    model="claude-opus-5-6",
) as response:
    print(response.headers.get("request-id"))

    for line in response.iter_lines():
        print(line)
```

The context manager is required so that the response is reliably closed.

`.with_streaming_response` reads the body only when you call a method such as one of these:

* **All at once:** `.read()`, `.text()`, or `.json()`
* **In pieces:** `.iter_bytes()`, `.iter_text()`, or `.iter_lines()`
* **As the object that the method returns:** `.parse()`

In the async client, use `async with`, loop over the `iter_` methods with `async for`, and await the others.
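For example, a minimal sketch that reads the body line by line with the async client (the `read_body_lines` name is hypothetical):

```python
from typing import TYPE_CHECKING

if TYPE_CHECKING:
    from anthropic import AsyncAnthropic


# Hypothetical helper, not part of the SDK
async def read_body_lines(client: "AsyncAnthropic", prompt: str) -> list[str]:
    """Collect the lines of the raw response body."""
    async with client.messages.with_streaming_response.create(
        max_tokens=1024,
        messages=[{"role": "user", "content": prompt}],
        model="claude-opus-5-6",
    ) as response:
        # The body is read here, as the loop consumes it
        return [line async for line in response.iter_lines()]
```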

By contrast, `.with_raw_response` reads the full body when you make the request, unless the method streams its result, as with `stream=True`. To stream Claude’s output as events, see the [Streaming responses](https://platform.claude.com/docs/en/cli-sdks-libraries/sdks/python#streaming-responses) section.

### Logging

The SDK uses the standard library `logging` module.

You can enable logging by setting the environment variable `ANTHROPIC_LOG` to `debug` or `info`. At `info`, the SDK logs a line for each request. At `debug`, it also logs request bodies, so your prompts appear in your logs. Debug logs can include credentials, so keep those logs private.

The following command sets the level to `debug`:

```bash
export ANTHROPIC_LOG=debug
```

### OpenTelemetry tracing

When your application registers an OpenTelemetry tracer provider, the SDK emits a span for each request that it sends. To send the spans to your observability platform, see [Set up OpenTelemetry with the Anthropic SDK](https://platform.claude.com/docs/en/manage-claude/opentelemetry/sdk).

### Making custom/undocumented requests

This library is typed for convenient access to the documented API, but you can still use it to access undocumented endpoints, parameters, or response properties.

#### Undocumented endpoints

To make requests to undocumented endpoints, use `client.get`, `client.post`, and the methods for other HTTP verbs. These requests respect the options on the client, such as retries.

```python
import httpx2
from anthropic import Anthropic

client = Anthropic()

response = client.post(
    "/foo",
    cast_to=httpx2.Response,
    body={"my_param": True},
)

print(response.json())
```

#### Undocumented request parameters

To send an extra parameter, use the `extra_query`, `extra_body`, and `extra_headers` request options.

<Warning>
  The `extra_` parameters override documented parameters of the same name. For security reasons, use these options only with trusted input data.
</Warning>
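The following minimal sketch shows where each option goes. The helper name and the `my_query_param`, `my_body_param`, and `x-my-header` keys are hypothetical placeholders, and the API might reject keys that it doesn’t recognize.

```python
from typing import TYPE_CHECKING

if TYPE_CHECKING:
    from anthropic import Anthropic
    from anthropic.types import Message


# Hypothetical helper; every extra key below is a placeholder
def create_with_extras(client: "Anthropic", prompt: str) -> "Message":
    """Send fixed, trusted extra values alongside the documented parameters."""
    return client.messages.create(
        max_tokens=1024,
        messages=[{"role": "user", "content": prompt}],
        model="claude-opus-5-6",
        extra_query={"my_query_param": "value"},  # added to the query string
        extra_body={"my_body_param": True},  # merged into the JSON body
        extra_headers={"x-my-header": "value"},  # added to the request headers
    )
```

The extra values are hard-coded so that user input can’t replace a documented parameter such as `model`.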

#### Undocumented response properties

To read an undocumented response property, access it as an attribute, such as `response.unknown_prop`. To get all extra fields on the Pydantic model as a dict, use `response.model_extra`.
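Because an undocumented property might not be in every response, a lookup with a fallback can be safer than attribute access. This is a minimal sketch, and `get_extra` is a hypothetical helper name.

```python
from typing import Any


# Hypothetical helper, not part of the SDK
def get_extra(response: Any, name: str, default: Any = None) -> Any:
    """Return an undocumented field, or `default` when it's absent."""
    # Pydantic's `model_extra` can be None, so fall back to an empty dict
    extras = response.model_extra or {}
    return extras.get(name, default)
```

For example, `get_extra(response, "unknown_prop")` returns `None` instead of raising `AttributeError` when the field is absent.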

### Configuring the HTTP client

The SDK sends requests with [httpx2](https://httpx2.pydantic.dev), an API-compatible fork of `httpx`. To customize the HTTP client, including proxies and transports, pass your own [httpx2 client](https://httpx2.pydantic.dev/api/#client) as `http_client`:

```python
from anthropic import Anthropic, DefaultHttpxClient

client = Anthropic(
    # Or use the `ANTHROPIC_BASE_URL` env var
    base_url="http://my.test.server.example.com:8083",
    http_client=DefaultHttpxClient(
        proxy="http://my.test.proxy.example.com",
    ),
)
```

If you pass both `proxy` and `transport` to `DefaultHttpxClient`, requests go through the proxy and don’t use the transport.

You can also customize the client per request with `with_options()`:

```python
client.with_options(http_client=DefaultHttpxClient(...))
```

<Note>
  Use `DefaultHttpxClient` and `DefaultAsyncHttpxClient` instead of raw `httpx2.Client` and `httpx2.AsyncClient` to ensure the SDK’s default configuration (such as timeouts and connection limits) is preserved. The `http_client` argument must be an `httpx2` client. Passing a client from the separate `httpx` package raises a `TypeError`.
</Note>

Tracing and mocking tools that patch `httpx` itself, such as OpenTelemetry’s `HTTPXClientInstrumentor`, Sentry’s `httpx` integration, `respx`, or `pytest-httpx`, do not see the SDK’s requests by default. To use them, call `httpx2.alias_httpx()` once at startup, before anything imports `httpx`. This makes `import httpx` resolve to `httpx2` for the whole process.

In `pytest`, a call in `conftest.py` runs too late for `respx` and `pytest-httpx` because their plugins import `httpx` first. Call `httpx2.alias_httpx()` in a module of your own, and run `python -m pytest -p <module>` to load that module first.
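Such a module can be a short piece of startup configuration. In this minimal sketch, the file name `httpx2_alias.py` is hypothetical, and the file is assumed to sit in the directory where you run the tests.

```python
# httpx2_alias.py (hypothetical file name)
import httpx2

# Must run before any pytest plugin imports `httpx`
httpx2.alias_httpx()
```

With that name, the command is `python -m pytest -p httpx2_alias`. Running through `python -m pytest` adds the current directory to `sys.path`, so pytest can import the module.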

### Managing HTTP resources

By default, the library closes underlying HTTP connections when the client is [garbage collected](https://docs.python.org/3/reference/datamodel.html#object.__del__). To close the client yourself, call the `.close()` method or use a context manager, which closes the client on exit.

```python
from anthropic import Anthropic

with Anthropic() as client:
    message = client.messages.create(...)

# HTTP client is automatically closed
```

## Beta features

Beta features let you try new functionality and give early feedback. You can check the availability of all of Claude’s capabilities and tools in the [Features overview](https://platform.claude.com/docs/en/build-with-claude/overview).

You can access most beta API features through the `beta` property of the client. To enable a beta feature, add its [beta header](https://platform.claude.com/docs/en/api/beta-headers) to the `betas` field when you create a message.

For example, to enable [context editing](https://platform.claude.com/docs/en/build-with-claude/context-editing):

```python
from anthropic import Anthropic

client = Anthropic()

response = client.beta.messages.create(
    model="claude-opus-5-6",
    max_tokens=1024,
    messages=[{"role": "user", "content": "Hello, Claude"}],
    betas=["context-management-2025-06-27"],
)
```

## Platform integrations

<Note>
  For detailed platform setup guides with code examples, see:

  * [Amazon Bedrock (`bedrock-mantle`)](https://platform.claude.com/docs/en/build-with-claude/claude-in-amazon-bedrock)
  * [Amazon Bedrock (`bedrock-runtime`)](https://platform.claude.com/docs/en/build-with-claude/claude-on-amazon-bedrock-legacy)
  * [Claude Platform on AWS](https://platform.claude.com/docs/en/build-with-claude/claude-platform-on-aws)
  * [Claude Models on Google Cloud (Google managed)](https://platform.claude.com/docs/en/build-with-claude/claude-models-on-google-cloud/google-managed)
  * [Microsoft Foundry](https://platform.claude.com/docs/en/build-with-claude/claude-in-microsoft-foundry)

  See also [Claude Models on Google Cloud (Anthropic managed)](https://platform.claude.com/docs/en/build-with-claude/claude-models-on-google-cloud/anthropic-managed).
</Note>

All six client classes are included in the base `anthropic` package:

| Provider | Client | Extra dependencies |
| ----- | ----- | ----- |
| Claude Models on Google Cloud (Google managed) | `from anthropic import AnthropicVertex` | `pip install "anthropic[vertex]"` |
| Bedrock | `from anthropic import AnthropicBedrockMantle` | `pip install "anthropic[bedrock]"` |
| Bedrock (`bedrock-runtime` path) | `from anthropic import AnthropicBedrock` | `pip install "anthropic[bedrock]"` |
| Claude Platform on AWS | `from anthropic import AnthropicAWS` | `pip install "anthropic[aws]"` |
| Claude Models on Google Cloud (Anthropic managed) | `from anthropic import AnthropicGoogleCloud` | `pip install "anthropic[google_cloud]"` |
| Foundry | `from anthropic import AnthropicFoundry` | None |

The `AnthropicAWS` client is in beta. Pass `workspace_id` to the constructor or set the `ANTHROPIC_AWS_WORKSPACE_ID` environment variable. The `AnthropicGoogleCloud` client is also in beta. Pass `workspace_id` to the constructor or set the `ANTHROPIC_GOOGLE_CLOUD_WORKSPACE_ID` environment variable. See [Project, location, and workspace resolution](https://platform.claude.com/docs/en/build-with-claude/claude-models-on-google-cloud/anthropic-managed#project-location-and-workspace-resolution) for how the client resolves the workspace ID.

Use `AnthropicBedrockMantle` with the `bedrock-mantle` endpoint, and `AnthropicBedrock` with the `InvokeModel` API on the `bedrock-runtime` endpoint.

## Semantic versioning

This package generally follows [SemVer](https://semver.org/spec/v2.0.0.html) conventions, though certain backward-incompatible changes may be released as minor versions:

1. Changes that only affect static types, without breaking runtime behavior.
2. Changes to library internals that are technically public but not intended or documented for external use.
3. Changes that aren’t expected to impact the vast majority of users in practice.

Every request to the Claude API uses an API version. With this SDK, your requests use the API version that was current when your SDK’s major version was released, so you move to a new API version by upgrading to a new major version. Version 2.0.0 is the first to use `2026-10-21`. See [Migrating to API version 2026-10-21](https://platform.claude.com/docs/en/api/migration-2026-10-21#upgrade) for how to upgrade.

### Determining the installed version

If you’ve upgraded to the latest version but don’t see the new features you expected, your Python environment is likely still using an older version. To check the version in use at runtime:

```python
import anthropic

print(anthropic.__version__)
```

## Additional resources

* [GitHub repository](https://github.com/anthropics/anthropic-sdk-python)
* [Python API Reference](https://platform.claude.com/docs/en/api/python)
* [Streaming messages](https://platform.claude.com/docs/en/build-with-claude/streaming)
* [Tool use with Claude](https://platform.claude.com/docs/en/agents-and-tools/tool-use/overview)