---
title: Ruby SDK
url: https://platform.claude.com/docs/en/cli-sdks-libraries/sdks/ruby
description: Install and configure the Anthropic Ruby SDK with Sorbet types, streaming helpers, and connection pooling
---

The Anthropic Ruby library provides access to the Claude API from any Ruby 3.2.0+ application. It ships with comprehensive types and docstrings in YARD, RBS, and RBI. It uses the standard library’s `net/http` as the HTTP transport and pools connections through the `connection_pool` gem.

<Info>
  This page covers what’s specific to the Ruby SDK. To use Claude’s features, such as tools and structured outputs, see the guides in the [Features overview](https://platform.claude.com/docs/en/build-with-claude/overview). For every API method and parameter, see the [Ruby API Reference](https://platform.claude.com/docs/en/api/ruby).
</Info>

## Installation

Add the gem to your application’s `Gemfile` with Bundler:

```bash
bundle add anthropic
```

## Requirements

Ruby 3.2.0 or higher.

## Usage

```ruby
require "anthropic"

anthropic = Anthropic::Client.new(
  api_key: ENV["ANTHROPIC_API_KEY"] # This is the default and can be omitted
)

message = anthropic.messages.create(
  max_tokens: 1024,
  messages: [{role: "user", content: "Hello, Claude"}],
  model: Anthropic::Model::CLAUDE_OPUS_5_6
)

message.content.each do |block|
  puts block.text if block.type == :text
end
```

For authentication options, including Workload Identity Federation, see [Authentication](https://platform.claude.com/docs/en/manage-claude/authentication). If your API key is a [personal or service account key](https://platform.claude.com/docs/en/manage-claude/api-keys#key-types) scoped to the organization, set the workspace ID in the `anthropic-workspace-id` request header. For this SDK’s per-request option, see [Select a workspace](https://platform.claude.com/docs/en/manage-claude/api-keys#select-a-workspace) on the Developer API keys page.
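
As a minimal sketch, you can also set the header yourself through `extra_headers`, the generic `request_options` entry for custom headers. The `create_in_workspace` helper is hypothetical and not part of the SDK.

```ruby
# Hypothetical helper: sends the workspace ID as a raw request header.
# `client` is an Anthropic::Client, and `params` are the usual message parameters.
# Any `request_options` in `params` are replaced by the ones set here.
def create_in_workspace(client, workspace_id, **params)
  client.messages.create(
    **params,
    request_options: {extra_headers: {"anthropic-workspace-id": workspace_id}}
  )
end
```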

If you sign in with `ant auth login`, the SDK doesn’t renew the access token that the sign-in stores. After the token expires, requests fail with an authentication error.

To renew the token, run `ant auth print-credentials --access-token > /dev/null`. If the token has expired or expires within 2 minutes, the command renews it and saves the new one. The redirect keeps the token out of your terminal and logs. The SDK reads the new token on its next request, so you don’t need to restart your application. If the command warns that it couldn’t renew the token, sign in again with `ant auth login`.
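
A long-running process could automate this renewal. The following sketch assumes that the `anthropic` gem is loaded and that `ant` is on your `PATH`. Both helper names are hypothetical.

```ruby
# Hypothetical helper: runs the renewal command with standard output discarded,
# so the token is never printed. Standard error is left alone.
def renew_ant_token
  system("ant", "auth", "print-credentials", "--access-token", out: File::NULL)
end

# Hypothetical helper: runs the block and, after an authentication error,
# renews the token and runs the block one more time.
def with_token_renewal
  yield
rescue Anthropic::Errors::AuthenticationError => e
  # `system` returns false or nil if the command failed or couldn't start.
  raise e unless renew_ant_token
  yield
end
```

Wrap a call as `with_token_renewal { anthropic.messages.create(**params) }`. The block runs at most twice, so a credential that stays invalid still raises an error instead of looping.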

## Streaming

The SDK supports streaming responses using Server-Sent Events (SSE).

```ruby
anthropic = Anthropic::Client.new
stream = anthropic.messages.stream(
  max_tokens: 1024,
  messages: [{role: "user", content: "Hello, Claude"}],
  model: Anthropic::Model::CLAUDE_OPUS_5_6
)

stream.each do |message|
  puts(message.type)
end
```

### Streaming helpers

The SDK provides several helpers for streaming messages. For example, `stream.text` yields only the text as it arrives:

```ruby
anthropic = Anthropic::Client.new
stream = anthropic.messages.stream(
  max_tokens: 1024,
  messages: [{role: :user, content: "Say hello there!"}],
  model: Anthropic::Model::CLAUDE_OPUS_5_6
)

stream.text.each do |text|
  print(text)
end
```

The stream that `anthropic.messages.stream(...)` returns also exposes other helpers, including accumulation and SDK-specific events.
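
To show what accumulation means for text, the following minimal sketch builds the full response by hand from `stream.text` while printing each piece. The `print_and_collect` helper is hypothetical, and the SDK’s own accumulation helpers may be a better fit.

```ruby
# Hypothetical helper: prints each piece of text as it arrives
# and returns the concatenated text once the stream ends.
def print_and_collect(stream, io: $stdout)
  full_text = +"" # a mutable string to append to
  stream.text.each do |text|
    io.print(text)
    full_text << text
  end
  full_text
end
```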

## Input schema and tool calling

The SDK provides helpers to define tool inputs as structured data classes and to run the tools automatically when Claude calls them. For detailed documentation on tool use patterns, including the tool runner, see [Tool runner (SDK)](https://platform.claude.com/docs/en/agents-and-tools/tool-use/tool-runner).

```ruby
anthropic = Anthropic::Client.new

# Describes the input that Claude must supply when it calls the tool
class CalculatorInput < Anthropic::BaseModel
  required :lhs, Float
  required :rhs, Float
  required :operator, Anthropic::InputSchema::EnumOf[:+, :-, :*, :/]
end

class Calculator < Anthropic::BaseTool
  input_schema CalculatorInput

  def call(expr)
    case expr.operator
    when :+ then expr.lhs + expr.rhs
    when :- then expr.lhs - expr.rhs
    when :* then expr.lhs * expr.rhs
    when :/ then expr.lhs / expr.rhs
    else raise ArgumentError, "Unsupported operator: #{expr.operator}"
    end
  end
end

# Automatically handles the tool execution loop
anthropic.beta.messages.tool_runner(
  model: Anthropic::Model::CLAUDE_OPUS_5_6,
  max_tokens: 1024,
  messages: [{role: "user", content: "What's 15 * 7?"}],
  tools: [Calculator.new]
).each_message { |message| puts message.content }
```

## Structured outputs

For a first example, see [Structured outputs](https://platform.claude.com/docs/en/build-with-claude/structured-outputs). For more options, see [Ruby SDK helpers](https://platform.claude.com/docs/en/build-with-claude/structured-outputs/sdk-helpers#ruby).

## Handling errors

The SDK raises a subclass of `Anthropic::Errors::APIError` when it can’t connect to the API or when the API returns an error response (4xx or 5xx). [SDK error types](https://platform.claude.com/docs/en/api/errors#sdk-error-types) lists the classes, and [Handle errors](https://platform.claude.com/docs/en/api/handle-errors) shows how to rescue them.

To see why a connection failed or timed out, read `cause` on the `Anthropic::Errors::APIConnectionError` or its subclass `APITimeoutError`. `cause` holds the underlying exception.
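
The following minimal sketch logs `cause` for both connection error types. It assumes that the `anthropic` gem is loaded, and the `create_or_warn` helper is hypothetical.

```ruby
# Hypothetical helper: returns the message, or logs the failure and returns nil.
def create_or_warn(client, **params)
  client.messages.create(**params)
rescue Anthropic::Errors::APITimeoutError => e
  warn("Timed out: #{e.cause.inspect}")
  nil
rescue Anthropic::Errors::APIConnectionError => e
  warn("Connection failed: #{e.cause.inspect}")
  nil
rescue Anthropic::Errors::APIError => e
  # Any other SDK error, such as a 4xx or 5xx response
  warn("API error: #{e.message}")
  nil
end
```

Ruby uses the first `rescue` clause that matches, so list subclasses before their parent classes. Otherwise, the `APIConnectionError` clause would also catch timeouts.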

## Retries

By default, the SDK retries certain errors up to two times (three attempts in all). It retries connection errors, timeouts, 408 Request Timeout, 409 Conflict, 429 Too Many Requests, and 5xx server errors.

If a response has an `x-should-retry` header (`true` or `false`), the SDK follows it instead of the status code. Between attempts, the SDK waits as long as the `retry-after` header says. If there is no such header, it uses a short exponential backoff.
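
These rules for HTTP responses can be sketched as follows. This is an illustration, not the SDK’s implementation: the method names are hypothetical, the `base` and `cap` values are assumptions, and it assumes lowercase header names and a `retry-after` value in seconds.

```ruby
RETRYABLE_STATUSES = [408, 409, 429].freeze

# Hypothetical: the x-should-retry header takes precedence over the status code.
def should_retry?(status, headers)
  case headers["x-should-retry"]
  when "true" then true
  when "false" then false
  else RETRYABLE_STATUSES.include?(status) || status.between?(500, 599)
  end
end

# Hypothetical: seconds to wait before a retry (`retry_number` starts at 0).
# `base` and `cap` are assumed values chosen for illustration.
def retry_delay(headers, retry_number, base: 0.5, cap: 8.0)
  # nil when the header is missing or isn't a number
  retry_after = Float(headers["retry-after"], exception: false)
  retry_after || [base * 2**retry_number, cap].min
end

should_retry?(429, {})                            # => true
should_retry?(503, {"x-should-retry" => "false"}) # => false
retry_delay({"retry-after" => "3"}, 0)            # => 3.0
retry_delay({}, 2)                                # => 2.0
```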

Use the `max_retries` option to configure or disable retries:

```ruby
# Configure the default for all requests:
anthropic = Anthropic::Client.new(
  max_retries: 0 # default is 2
)

# Or, configure per-request:
anthropic.messages.create(
  max_tokens: 1024,
  messages: [{role: "user", content: "Hello, Claude"}],
  model: :"claude-opus-5-6",
  request_options: {max_retries: 5}
)
```

## Timeouts

By default, non-streaming requests time out after 10 minutes. Use the `timeout` option (in seconds) to change this limit:

```ruby
# Configure the default for all requests:
anthropic = Anthropic::Client.new(
  timeout: 20 # 20 seconds (default is 10 minutes)
)

# Or, configure per-request:
anthropic.messages.create(
  max_tokens: 1024,
  messages: [{role: "user", content: "Hello, Claude"}],
  model: :"claude-opus-5-6",
  request_options: {timeout: 5}
)
```

On timeout, the SDK raises `Anthropic::Errors::APITimeoutError`. Requests that time out are retried by default.
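
The following minimal sketch keeps the wait close to the timeout by disabling retries for one request. The `create_single_attempt` helper is hypothetical.

```ruby
# Hypothetical helper: makes one attempt, limited to `seconds`.
def create_single_attempt(client, seconds, **params)
  client.messages.create(
    **params,
    request_options: {timeout: seconds, max_retries: 0}
  )
end
```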

By default, a stream that has started fails after 5 minutes with no data. To change that limit, set `stream_idle_timeout` (in seconds, or `nil` for no limit) on the client or in `request_options`. A `timeout` set either way also ends any stream that runs longer than that.
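
The two limits measure different things, so you can set both for one stream. The following minimal sketch passes them through `request_options`. The `stream_with_limits` helper and its `idle` and `total` parameters are hypothetical.

```ruby
# Hypothetical helper: opens a stream with two separate limits, in seconds.
def stream_with_limits(client, idle:, total:, **params)
  client.messages.stream(
    **params,
    request_options: {
      stream_idle_timeout: idle, # longest gap with no data (nil for no limit)
      timeout: total             # longest the whole stream can run
    }
  )
end
```

For example, `idle: 30, total: 300` fails a stream that stalls for 30 seconds and ends any stream that runs longer than 5 minutes.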

## Pagination

List methods in the Claude API are paginated.

Each list response includes an auto-paginating iterator, so you don’t have to request successive pages manually:

```ruby
anthropic = Anthropic::Client.new
page = anthropic.messages.batches.list(limit: 20)

# Fetch single item from page.
batch = page.data[0]
puts(batch.id)

# Automatically fetches more pages as needed.
page.auto_paging_each do |batch|
  puts(batch.id)
end
```

For more granular control over pages, use the `#next_page?` and `#next_page` methods:

```ruby
anthropic = Anthropic::Client.new
page = anthropic.messages.batches.list(limit: 20)
loop do
  page.data&.each { |batch| puts(batch.id) }
  break unless page.next_page?
  page = page.next_page
end
```

## File uploads

You can pass a file upload parameter as raw contents, a [`Pathname`](https://rubyapi.org/3.2/o/pathname) instance, a [`StringIO`](https://rubyapi.org/3.2/o/stringio), an `Anthropic::FilePart`, or a raw `IO` descriptor.

```ruby
require "pathname"

anthropic = Anthropic::Client.new

# Use `Pathname` to send the file name, avoid paging a large file into memory, or both:
file_metadata = anthropic.files.upload(file: Pathname("/path/to/file"))

# Alternatively, pass file contents or a `StringIO` directly:
file_metadata = anthropic.files.upload(file: File.read("/path/to/file"))

# Or, to control the file name, the content type, or both:
file = Anthropic::FilePart.new(File.read("/path/to/file"), filename: "/path/to/file", content_type: "...")
file_metadata = anthropic.files.upload(file: file)

puts(file_metadata.id)
```

Passing a raw `IO` descriptor disables retries, because the library can’t determine whether the descriptor is a file or a pipe, and a pipe can’t be rewound.
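
If the data fits in memory, one workaround is to read it into a `StringIO` first. The `buffer_for_upload` helper is hypothetical.

```ruby
require "stringio"

# Hypothetical helper: reads a pipe or other IO to the end
# and returns a rewindable in-memory copy.
def buffer_for_upload(io)
  StringIO.new(io.binmode.read)
end
```

Use it as `anthropic.files.upload(file: buffer_for_upload($stdin))`. For large files on disk, prefer `Pathname`, which avoids loading the whole file into memory.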

## Sorbet

This library provides comprehensive [RBI](https://sorbet.org/docs/rbi) definitions and has no dependency on `sorbet-runtime`.

You can provide type-safe request parameters as follows:

```ruby
anthropic = Anthropic::Client.new
anthropic.messages.create(
  max_tokens: 1024,
  messages: [Anthropic::MessageParam.new(role: "user", content: "Hello, Claude")],
  model: Anthropic::Model::CLAUDE_OPUS_5_6
)
```

Or, equivalently:

```ruby
anthropic = Anthropic::Client.new
# Hashes work, but are not type-safe:
anthropic.messages.create(
  max_tokens: 1024,
  messages: [{role: "user", content: "Hello, Claude"}],
  model: Anthropic::Model::CLAUDE_OPUS_5_6
)

# You can also splat a full Params class:
params = Anthropic::MessageCreateParams.new(
  max_tokens: 1024,
  messages: [Anthropic::MessageParam.new(role: "user", content: "Hello, Claude")],
  model: Anthropic::Model::CLAUDE_OPUS_5_6
)
anthropic.messages.create(**params)
```

### Enums

Because this library does not depend on `sorbet-runtime`, it cannot provide [`T::Enum`](https://sorbet.org/docs/tenum) instances. Instead, the SDK provides “tagged symbols,” which are always primitives at runtime:

```ruby
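# The constant's value is the symbol :auto, so this prints "auto"
puts(Anthropic::MessageCreateParams::ServiceTier::AUTO)

# Reported by the Sorbet type checker; running this line requires `sorbet-runtime`.
# Revealed type: `T.all(Anthropic::MessageCreateParams::ServiceTier, Symbol)`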
T.reveal_type(Anthropic::MessageCreateParams::ServiceTier::AUTO)
```

Enum parameters have a “relaxed” type, so you can pass either enum constants or their literal values:

```ruby
anthropic = Anthropic::Client.new
# Using the enum constants preserves the tagged type information:
anthropic.messages.create(
  max_tokens: 1024,
  messages: [{role: "user", content: "Hello, Claude"}],
  model: Anthropic::Model::CLAUDE_OPUS_5_6,
  service_tier: Anthropic::MessageCreateParams::ServiceTier::AUTO
)

# Literal values are also permissible:
anthropic.messages.create(
  max_tokens: 1024,
  messages: [{role: "user", content: "Hello, Claude"}],
  model: :"claude-opus-5-6",
  service_tier: :auto
)
```

## BaseModel

All parameter and response objects inherit from `Anthropic::Internal::Type::BaseModel`, which provides several conveniences, including:

1. Access to all fields, including unknown ones, with `obj[:prop]` syntax. Pattern matching, such as `obj => {prop: prop}`, can destructure known fields.

2. Structural equivalence for equality. If two API calls return the same values, comparing the responses with `==` returns true.

3. Pretty-printing of both instances and the classes themselves.

4. Helpers such as `#to_h`, `#deep_to_h`, `#to_json`, and `#to_yaml`.
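
The following minimal sketch shows both kinds of field access on a message response. The `summarize` helper is hypothetical, and `my_undocumented_property` is a placeholder for any field that the SDK doesn’t define.

```ruby
# Hypothetical helper: reads known fields with pattern matching
# and an unknown field with `[]`.
def summarize(message)
  # Binds the local variables `id` and `content`
  message => {id:, content:}

  {
    id: id,
    block_count: content.length,
    extra: message[:my_undocumented_property] # placeholder field name
  }
end
```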

## Concurrency and connection pooling

`Anthropic::Client` instances are thread-safe, but they are fork-safe only when there are no in-flight HTTP requests.

Each instance of `Anthropic::Client` has its own HTTP connection pool with a default size of 99. In most settings, create the client once per application and reuse it.

When all connections in the pool are checked out, requests wait for one to become available. The time spent waiting counts toward the request timeout.

Unless otherwise specified, other classes in the SDK do not have locks protecting their underlying data structure.
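
The following minimal sketch shares one client across threads and keeps the number of in-flight requests below the pool size. The `ask_all` helper is hypothetical, and the concurrency of 10 is an arbitrary choice.

```ruby
# Hypothetical helper: sends prompts in groups over one shared client
# and returns the responses in the same order as the prompts.
def ask_all(client, prompts, concurrency: 10) # assumed value, below the pool size
  prompts.each_slice(concurrency).flat_map do |slice|
    threads = slice.map do |prompt|
      Thread.new do
        client.messages.create(
          max_tokens: 1024,
          messages: [{role: "user", content: prompt}],
          model: :"claude-opus-5-6"
        )
      end
    end
    # `value` waits for the thread and re-raises any error from it
    threads.map(&:value)
  end
end
```

Each thread builds its own parameters and returns its own response, so the client is the only SDK object that the threads share.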

## OpenTelemetry tracing

When your application registers an OpenTelemetry tracer provider, the SDK emits a span for each request that it sends. To send the spans to your observability platform, see [Set up OpenTelemetry with the Anthropic SDK](https://platform.claude.com/docs/en/manage-claude/opentelemetry/sdk).
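
As a minimal configuration sketch, assuming that you use the `opentelemetry-sdk` gem, `OpenTelemetry::SDK.configure` registers a global tracer provider. The service name is a placeholder, and exporter setup is omitted.

```ruby
require "opentelemetry/sdk" # assumption: from the opentelemetry-sdk gem

# Run once at startup, before sending requests
OpenTelemetry::SDK.configure do |c|
  c.service_name = "my-app" # placeholder name
end
```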

## Making custom or undocumented requests

### Undocumented properties

You can send undocumented parameters to any endpoint and read undocumented response properties. The example in this section shows both.

<Warning>
  Values in the `extra_` options override documented parameters of the same name. For security reasons, use these options only with trusted input data.
</Warning>

```ruby
anthropic = Anthropic::Client.new
value = "example"
message =
  anthropic.messages.create(
    max_tokens: 1024,
    messages: [{role: "user", content: "Hello, Claude"}],
    model: :"claude-opus-5-6",
    request_options: {
      extra_query: {my_query_parameter: value},
      extra_body: {my_body_parameter: value},
      extra_headers: {"my-header": value}
    }
  )

puts(message[:my_undocumented_property])
```

### Undocumented request parameters

To send an extra parameter explicitly, use `extra_query`, `extra_body`, or `extra_headers` under `request_options:`, as shown in the previous example.

### Undocumented endpoints

To call an undocumented endpoint while keeping client features such as authentication and retries, use `anthropic.request`:

```ruby
anthropic = Anthropic::Client.new
response = anthropic.request(
  method: :post,
  path: "/undocumented/endpoint",
  query: {"dog": "woof"},
  headers: {"useful-header": "interesting-value"},
  body: {"hello": "world"}
)
```

## Platform integrations

<Note>
  For detailed platform setup guides with code examples, see:

  * [Amazon Bedrock (`bedrock-mantle`)](https://platform.claude.com/docs/en/build-with-claude/claude-in-amazon-bedrock)
  * [Amazon Bedrock (`bedrock-runtime`)](https://platform.claude.com/docs/en/build-with-claude/claude-on-amazon-bedrock-legacy)
  * [Claude Platform on AWS](https://platform.claude.com/docs/en/build-with-claude/claude-platform-on-aws)
  * [Claude Models on Google Cloud (Google managed)](https://platform.claude.com/docs/en/build-with-claude/claude-models-on-google-cloud/google-managed)
  * [Microsoft Foundry](https://platform.claude.com/docs/en/build-with-claude/claude-in-microsoft-foundry)

  See also [Claude Models on Google Cloud (Anthropic managed)](https://platform.claude.com/docs/en/build-with-claude/claude-models-on-google-cloud/anthropic-managed).
</Note>

The Ruby SDK supports the following platforms:

* **Claude Models on Google Cloud (Google managed):** `Anthropic::VertexClient`. Requires the `googleauth` gem.
* **Bedrock:** `Anthropic::BedrockMantleClient`, or `Anthropic::BedrockClient` for the `bedrock-runtime` path. `Anthropic::BedrockMantleClient` requires the `aws-sdk-core` gem; `Anthropic::BedrockClient` requires the `aws-sdk-bedrockruntime` gem.
* **Claude Platform on AWS:** Part of the main `anthropic` gem (requires the `aws-sdk-core` gem). Provides `Anthropic::AWSClient`. Pass `workspace_id:` to the constructor or set the `ANTHROPIC_AWS_WORKSPACE_ID` environment variable (see [Workspaces](https://platform.claude.com/docs/en/build-with-claude/claude-platform-on-aws#workspaces)). Available in beta.
* **Foundry:** Part of the main `anthropic` gem. Provides `Anthropic::FoundryClient`. Pass `resource:` and `api_key:` (or `azure_ad_token_provider:` for Microsoft Entra ID) to the constructor, or set the `ANTHROPIC_FOUNDRY_RESOURCE` and `ANTHROPIC_FOUNDRY_API_KEY` environment variables.

Use `Anthropic::BedrockMantleClient` with the `bedrock-mantle` endpoint, and `Anthropic::BedrockClient` with the `InvokeModel` API on the `bedrock-runtime` endpoint.

The Ruby SDK also supports Claude Models on Google Cloud (Anthropic managed) through `Anthropic::GoogleCloudClient`. This client is in beta. It ships in the main `anthropic` gem and needs the `googleauth` gem. Pass `workspace_id:` to the constructor or set the `ANTHROPIC_GOOGLE_CLOUD_WORKSPACE_ID` environment variable. See [Project, location, and workspace resolution](https://platform.claude.com/docs/en/build-with-claude/claude-models-on-google-cloud/anthropic-managed#project-location-and-workspace-resolution) for how the client resolves the workspace ID.
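
The following minimal sketch passes the constructor arguments described in this section explicitly. It assumes that the `anthropic` gem is loaded and that any other settings a client needs, such as cloud credentials, are already available in the environment. The `build_client` helper and its platform symbols are hypothetical.

```ruby
# Hypothetical helper: builds a platform client from environment variables.
# Assumption: other settings, such as cloud credentials, come from the environment.
# `fetch` raises KeyError if a variable is missing, so misconfiguration fails early.
def build_client(platform, env = ENV)
  case platform
  when :aws # requires the aws-sdk-core gem
    Anthropic::AWSClient.new(workspace_id: env.fetch("ANTHROPIC_AWS_WORKSPACE_ID"))
  when :foundry
    Anthropic::FoundryClient.new(
      resource: env.fetch("ANTHROPIC_FOUNDRY_RESOURCE"),
      api_key: env.fetch("ANTHROPIC_FOUNDRY_API_KEY")
    )
  when :google_cloud # requires the googleauth gem
    Anthropic::GoogleCloudClient.new(
      workspace_id: env.fetch("ANTHROPIC_GOOGLE_CLOUD_WORKSPACE_ID")
    )
  else
    raise ArgumentError, "Unsupported platform: #{platform}"
  end
end
```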

## Semantic versioning

This package follows [SemVer](https://semver.org/spec/v2.0.0.html) conventions. It treats improvements to the (non-runtime) `*.rbi` and `*.rbs` type definitions as non-breaking changes.

Every request to the Claude API uses an API version. With this SDK, your requests use the API version that was current when your SDK’s major version was released, so you move to a new API version by upgrading to a new major version. Version 2.0.0 is the first to use `2026-10-21`. See [Migrating to API version 2026-10-21](https://platform.claude.com/docs/en/api/migration-2026-10-21#upgrade) for how to upgrade.
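
Because the API version follows the major version, pinning the major version in your `Gemfile` also keeps the API version fixed. This minimal sketch assumes that you want to stay on version 2.

```ruby
# Gemfile
# Allows 2.0 and later 2.x releases, but not 3.0 (assumption: staying on version 2)
gem "anthropic", "~> 2.0"
```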

## Additional resources

* [GitHub repository](https://github.com/anthropics/anthropic-sdk-ruby)
* [YARD documentation](https://gemdocs.org/gems/anthropic)
* [Ruby API Reference](https://platform.claude.com/docs/en/api/ruby)
* [Streaming Messages](https://platform.claude.com/docs/en/build-with-claude/streaming)