---
title: Rust SDK
url: https://platform.claude.com/docs/en/cli-sdks-libraries/sdks/rust
description: Install and configure the Anthropic Rust SDK with async calls, typed requests and responses, and streaming helpers
---

The Anthropic Rust SDK provides convenient access to the Claude API from Rust applications. It’s async, and every request and response is typed.

<Info>
  The Rust SDK is in beta. Minor releases before version 1.0 can include breaking changes.
</Info>

## Installation

Add the SDK and the [Tokio runtime](https://tokio.rs) to your project:

```bash
cargo add anthropic
cargo add tokio --features macros,rt-multi-thread
```

## Requirements

The SDK requires Rust 1.94.1 or later. The code samples in these docs are written for the latest stable version.

## Usage

```rust
use anthropic::{
    Client,
    types::messages::{MessageCreateParams, MessageParam, Model},
};

#[tokio::main]
async fn main() -> anthropic::Result<()> {
    let client = Client::from_env()?;

    let params = MessageCreateParams::builder()
        .model(Model::ClaudeOpus5_6)
        .max_tokens(1024)
        .messages([MessageParam::user("Hello, Claude")])
        .build();
    let message = client.messages().create(params).await?;
    println!("{}", message.text());
    Ok(())
}
```

To configure the client in code, use `ClientBuilder::from_env()`:

```rust
use anthropic::ClientBuilder;

let client = ClientBuilder::from_env()
    .api_key("my-anthropic-api-key")
    .build()?;
```

For authentication options, including Workload Identity Federation, see [Authentication](https://platform.claude.com/docs/en/manage-claude/authentication). If your API key is a [personal or service account key](https://platform.claude.com/docs/en/manage-claude/api-keys#key-types) scoped to the organization, set the workspace ID in the `anthropic-workspace-id` request header. For this SDK’s per-request option, see [Select a workspace](https://platform.claude.com/docs/en/manage-claude/api-keys#select-a-workspace) on the Developer API keys page.

### Access tokens

To send your own access tokens, for example to a gateway behind your company’s sign-in, pass an async function that fetches a token to the client builder’s `credentials()` method. The client caches the token and refreshes it before it expires or after a 401 response. This example uses the [`oauth2` crate](https://docs.rs/oauth2):

```rust
// cargo add anyhow oauth2
use anthropic::{ClientBuilder, credentials::AccessToken};
use oauth2::{
    ClientId, ClientSecret, TokenResponse, TokenUrl,
    basic::BasicClient,
    reqwest::{self, redirect},
};

#[tokio::main]
async fn main() -> anyhow::Result<()> {
    let token_url = TokenUrl::new("https://auth.example.com/oauth/token".into())?;
    let oauth = BasicClient::new(ClientId::new("my-client-id".into()))
        .set_client_secret(ClientSecret::new("my-client-secret".into()))
        .set_token_uri(token_url);
    // Disable redirects so the client secret isn't forwarded to another address
    let http = reqwest::Client::builder()
        .redirect(redirect::Policy::none())
        .build()?;

    let client = ClientBuilder::from_env()
        .base_url("https://gateway.example.com")
        .credentials(async move || {
            let request = oauth.exchange_client_credentials();
            let token = request.request_async(&http).await?;
            let access_token = AccessToken::new(token.access_token().secret());
            anyhow::Ok(match token.expires_in() {
                Some(lifetime) => access_token.expires_in(lifetime),
                None => access_token,
            })
        })
        .build()?;
    Ok(())
}
```
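
To show when your function gets called, here is a minimal synchronous sketch of the caching rules described above. `TokenCache`, its methods, and the refresh margin are hypothetical, and the SDK’s own cache may differ in detail.

```rust
use std::time::{Duration, Instant};

/// Hypothetical cache for illustration; not an SDK type.
struct TokenCache<F> {
    /// Returns a new token and how long it lasts
    fetch: F,
    cached: Option<(String, Instant)>,
    /// How long before expiry to refresh
    margin: Duration,
}

impl<F: FnMut() -> (String, Duration)> TokenCache<F> {
    fn new(fetch: F, margin: Duration) -> Self {
        Self { fetch, cached: None, margin }
    }

    fn token(&mut self, now: Instant) -> String {
        match &self.cached {
            // Still valid, with the margin to spare
            Some((token, expires_at)) if now + self.margin < *expires_at => {
                return token.clone();
            }
            _ => {}
        }
        let (token, lifetime) = (self.fetch)();
        self.cached = Some((token.clone(), now + lifetime));
        token
    }

    /// Call after a 401 response so the next `token()` fetches a new one
    fn invalidate(&mut self) {
        self.cached = None;
    }
}
```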

### Request parameters

`MessageCreateParams::builder()` returns a builder with a method for each parameter. If you leave out a required parameter, your code doesn’t compile:

```rust
let question = MessageParam::user("Hello, Claude");
let params = MessageCreateParams::builder()
    .model(Model::ClaudeOpus5_6)
    .max_tokens(1024)
    .messages([question])
    .system("Be brief.")
    .thinking(ThinkingConfigAdaptive::new())
    .output_config(OutputConfig::new().effort(EffortLevel::High))
    .build();
let message = client.messages().create(params).await?;
```
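
One common way to get this compile-time check in Rust is the typestate pattern, in which the builder’s type records which required fields are set. This sketch uses hypothetical `Params`, `Builder`, and `Missing` types, and it isn’t necessarily how the SDK’s builder is written:

```rust
/// Hypothetical marker for a required field that isn't set yet
struct Missing;

/// Hypothetical parameters with two required fields and one optional field
struct Params {
    model: String,
    max_tokens: u32,
    system: Option<String>,
}

struct Builder<M, T> {
    model: M,
    max_tokens: T,
    system: Option<String>,
}

impl Params {
    fn builder() -> Builder<Missing, Missing> {
        Builder { model: Missing, max_tokens: Missing, system: None }
    }
}

impl<T> Builder<Missing, T> {
    // Setting a required field changes the builder's type
    fn model(self, model: &str) -> Builder<String, T> {
        Builder { model: model.to_string(), max_tokens: self.max_tokens, system: self.system }
    }
}

impl<M> Builder<M, Missing> {
    fn max_tokens(self, max_tokens: u32) -> Builder<M, u32> {
        Builder { model: self.model, max_tokens, system: self.system }
    }
}

impl<M, T> Builder<M, T> {
    // An optional field leaves the type unchanged
    fn system(mut self, system: &str) -> Self {
        self.system = Some(system.to_string());
        self
    }
}

impl Builder<String, u32> {
    // Only available once both required fields are set
    fn build(self) -> Params {
        Params { model: self.model, max_tokens: self.max_tokens, system: self.system }
    }
}
```

In this sketch, `Params::builder().model("m").build()` is rejected because `Builder<String, Missing>` has no `build()` method.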

### Content blocks

`text()` returns a reply’s text. To read other content, match on its blocks:

```rust
let message = client.messages().create(params).await?;
for block in &message.content {
    match block {
        ContentBlock::Thinking(block) => println!("Thinking: {}", block.thinking),
        ContentBlock::Text(block) => println!("{}", block.text),
        _ => {}
    }
}
```

### Conversations

To continue a conversation, add the reply and your next message to the parameters:

```rust
let reply = client.messages().create(&params).await?;
let params = params
    .add_message(reply)
    .add_message(MessageParam::user("Tell me more."));
let reply = client.messages().create(&params).await?;
```

### Images and documents

Create images and documents from bytes, a URL, base64 data, or an [uploaded file](https://platform.claude.com/docs/en/cli-sdks-libraries/sdks/rust#file-uploads):

```rust
// cargo add tokio --features fs
let chart = tokio::fs::read("chart.png").await?;
let question = MessageParam::user([
    ImageBlockParam::from_bytes(chart, Base64ImageSourceMediaType::Png).into(),
    ImageBlockParam::from_url("https://example.com/photo.jpg").into(),
    ImageBlockParam::from_base64("iVBORw0KGgo=", Base64ImageSourceMediaType::Png).into(),
    DocumentBlockParam::from_file_id("file_abc123").into(),
    ContentBlockParam::text("How do these compare?"),
]);
```
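
`from_bytes()` and `from_base64()` take a media type along with the image data. If you don’t know the format in advance, one option is to check the file’s leading bytes. `image_media_type` is a hypothetical helper, and mapping its result to a `Base64ImageSourceMediaType` variant is left to you:

```rust
/// Hypothetical helper: guess an image's media type from its file signature.
fn image_media_type(bytes: &[u8]) -> Option<&'static str> {
    if bytes.starts_with(b"\x89PNG\r\n\x1a\n") {
        Some("image/png")
    } else if bytes.starts_with(b"\xff\xd8\xff") {
        Some("image/jpeg")
    } else if bytes.starts_with(b"GIF87a") || bytes.starts_with(b"GIF89a") {
        Some("image/gif")
    } else if bytes.starts_with(b"RIFF") && bytes.get(8..12) == Some(&b"WEBP"[..]) {
        // WebP is a RIFF container: "RIFF", a 4-byte size, then "WEBP"
        Some("image/webp")
    } else {
        None
    }
}
```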

## Streaming

`create_stream()` returns events as they arrive. Call `accumulate()` before `.await` to also build the message:

```rust
let mut stream = client.messages().create_stream(params).accumulate().await?;
while let Some(event) = stream.try_next().await? {
    if let Some(text) = event.text_delta() {
        print!("{text}");
    }
}
let message = stream.final_message().await?;
println!("\n{} output tokens", message.usage.output_tokens);
```
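
As a rough model of accumulation, this sketch passes each piece of text to a callback while it also builds the final result. `Event`, `Accumulated`, and `consume` are hypothetical and much simpler than the SDK’s event types, and the sketch assumes that usage arrives as a running total:

```rust
/// Hypothetical, simplified stream events
enum Event {
    TextDelta(String),
    Usage { output_tokens: u32 },
    Other,
}

#[derive(Default)]
struct Accumulated {
    text: String,
    output_tokens: u32,
}

fn consume(events: impl IntoIterator<Item = Event>, mut on_text: impl FnMut(&str)) -> Accumulated {
    let mut message = Accumulated::default();
    for event in events {
        match event {
            Event::TextDelta(text) => {
                // Show the text now, and keep it for the final message
                on_text(&text);
                message.text.push_str(&text);
            }
            // Assumption: the count is a running total, so replace it
            Event::Usage { output_tokens } => message.output_tokens = output_tokens,
            Event::Other => {}
        }
    }
    message
}
```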

To cancel a stream, or any other request that hasn’t finished, drop it.
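
Rust drops a value when its owner goes out of scope, so leaving a loop early can be enough to cancel. This sketch uses a hypothetical synchronous `FakeStream` in place of the SDK’s stream to show when the drop happens:

```rust
use std::cell::Cell;
use std::rc::Rc;

/// Hypothetical stand-in for a response stream
struct FakeStream {
    deltas: std::vec::IntoIter<&'static str>,
    open: Rc<Cell<bool>>,
}

impl Iterator for FakeStream {
    type Item = &'static str;

    fn next(&mut self) -> Option<Self::Item> {
        self.deltas.next()
    }
}

impl Drop for FakeStream {
    // Stands in for closing the connection
    fn drop(&mut self) {
        self.open.set(false);
    }
}

/// Reads until the text is at least `limit` bytes long, then stops
fn read_until(stream: FakeStream, limit: usize) -> String {
    let mut text = String::new();
    // The loop owns the stream, so it's dropped when the loop ends
    for delta in stream {
        text.push_str(delta);
        if text.len() >= limit {
            break;
        }
    }
    text
}
```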

Use streaming for requests with a large `max_tokens` value, because the SDK returns an error if you send them without streaming. To get only the finished message, skip the loop:

```rust
let params = MessageCreateParams::builder()
    .model(Model::ClaudeOpus5_6)
    .max_tokens(64_000)
    .messages([question])
    .build();
let stream = client.messages().create_stream(params).accumulate().await?;
let message = stream.final_message().await?;
```

## Tool use

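With the `schemars` [Cargo feature](https://platform.claude.com/docs/en/cli-sdks-libraries/sdks/rust#cargo-features), you can define a tool’s input as a Rust type instead of writing a JSON schema by hand. [`schemars`](https://docs.rs/schemars) derives the schema from the type and its doc comments, and `parse_input()` gives you each tool call’s input as that type: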

```rust
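// cargo add anthropic schemars serde --features anthropic/schemars,serde/derive
use anthropic::{
    Client,
    // Assumes `StopReason` and `Tool` are in the same module as the other message types
    types::messages::{MessageCreateParams, MessageParam, Model, StopReason, Tool},
};
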
#[derive(serde::Deserialize, schemars::JsonSchema)]
struct GetWeather {
    /// The city to look up
    city: String,
}

#[tokio::main]
async fn main() -> anthropic::Result<()> {
    let client = Client::from_env()?;

    let tool = Tool::for_type::<GetWeather>("get_weather").description("Get the weather in a city");
    let question = MessageParam::user("What's the weather in Paris?");
    let mut params = MessageCreateParams::builder()
        .model(Model::ClaudeOpus5_6)
        .max_tokens(1024)
        .add_tool(tool)
        .messages([question])
        .build();
    let mut reply = client.messages().create(&params).await?;

    // Answer tool calls until Claude is done
    while reply.stop_reason == Some(StopReason::ToolUse) {
        let results = reply
            .tool_uses()
            .map(|call| {
                let GetWeather { city } = call.parse_input()?;
                Ok(call.result(format!("It's sunny in {city}")))
            })
            .collect::<anthropic::Result<Vec<_>>>()?;
        params = params
            .add_message(reply)
            .add_message(MessageParam::user(results));
        reply = client.messages().create(&params).await?;
    }
    println!("{}", reply.text());
    Ok(())
}
```

## Structured outputs

With the `schemars` [Cargo feature](https://platform.claude.com/docs/en/cli-sdks-libraries/sdks/rust#cargo-features), `parse()` makes Claude reply with JSON that matches your Rust type, and deserializes it:

```rust
// cargo add anthropic schemars serde --features anthropic/schemars,serde/derive
use anthropic::{
    Client,
    types::messages::{MessageCreateParams, MessageParam, Model},
};

#[derive(serde::Deserialize, schemars::JsonSchema)]
struct Order {
    product: String,
    /// Unit price in dollars
    price: f64,
}

#[tokio::main]
async fn main() -> anthropic::Result<()> {
    let client = Client::from_env()?;

    let question = MessageParam::user("Extract the order: one notebook for $4.50");
    let params = MessageCreateParams::builder()
        .model(Model::ClaudeOpus5_6)
        .max_tokens(1024)
        .messages([question])
        .build();
    let reply = client.messages().parse::<Order>(params).await?;

    let Order { product, price } = reply.parsed_output?;
    println!("{product}: ${price}");
    Ok(())
}
```

For more on structured outputs, see [Structured outputs](https://platform.claude.com/docs/en/build-with-claude/structured-outputs).

## Handling errors

A failed call returns a `CallError`. Match on `CallError::Api` to handle an [error from the API](https://platform.claude.com/docs/en/api/errors), such as a rate limit:

```rust
match client.messages().create(params).await {
    Ok(message) => println!("{}", message.text()),
    Err(CallError::Api(error)) if error.kind() == ApiErrorKind::RateLimit => {
        eprintln!("Rate limited: {error}");
    }
    Err(error) => return Err(error.into()),
}
```

### Response validation

If a response doesn’t match its type, the call returns a `CallError::Decode` error. Call `unvalidated()` on the error to read the response one field at a time:

```rust
match client.messages().create(params).await {
    Ok(message) => println!("{}", message.id),
    Err(CallError::Decode(error)) => {
        eprintln!("{error}");
        if let Some(message) = error.unvalidated::<Message>() {
            println!("{}", message.id()?);
        }
    }
    Err(error) => return Err(error.into()),
}
```

## Retries

By default, the SDK retries a failed request up to two times (three attempts in all). It retries connection errors, timeouts, 408 Request Timeout, 409 Conflict, 429 Too Many Requests, and 5xx server errors.

If a response has an `x-should-retry` header (`true` or `false`), the SDK follows the header instead of the status code. Between attempts, the SDK waits as long as the `retry-after` header says. Without that header, it uses a short exponential backoff.

To avoid duplicate resources, the SDK retries some create methods, such as `client.messages().batches().create()`, only after a 429 or if it can’t connect.
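
The rules above, apart from the one for create methods, can be sketched as two small functions. `Failure`, `should_retry`, and `delay` are hypothetical names:

```rust
use std::time::Duration;

/// Hypothetical summary of how an attempt failed
enum Failure {
    CannotConnect,
    ConnectionLost,
    Timeout,
    /// `should_retry` holds the parsed `x-should-retry` header, if present
    Status { code: u16, should_retry: Option<bool> },
}

fn should_retry(failure: &Failure) -> bool {
    match *failure {
        // Connection errors and timeouts are retried
        Failure::CannotConnect | Failure::ConnectionLost | Failure::Timeout => true,
        Failure::Status { should_retry: Some(header), .. } => header,
        Failure::Status { code, .. } => matches!(code, 408 | 409 | 429 | 500..=599),
    }
}

/// `retry` counts from 0. Exponential backoff from 0.5 to 8 seconds.
fn delay(retry: u32, retry_after: Option<Duration>) -> Duration {
    retry_after.unwrap_or_else(|| Duration::from_millis(500) * 2u32.pow(retry.min(4)))
}
```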

Use `max_retries()` to configure or disable retries:

```rust
// Configure the default for all requests:
let client = ClientBuilder::from_env().max_retries(0).build()?;
// Or, configure per-request:
let message = client.messages().create(params).max_retries(5).await?;
```

## Timeouts

By default, requests time out after 10 minutes. Use `timeout()` to change this for the client or for one request:

```rust
use anthropic::ClientBuilder;
use std::time::Duration;

// Configure the default for all requests:
let client = ClientBuilder::from_env()
    .timeout(Duration::from_mins(1))
    .build()?;
// Or, configure per-request:
let message = client
    .messages()
    .create(params)
    .timeout(Duration::from_secs(20))
    .await?;
```

## Pagination

List methods return one page at a time. To read every item, use `auto_pager()`, which fetches more pages as needed:

```rust
let mut models = client.models().list(ModelListParams::new()).auto_pager();
while let Some(model) = models.try_next().await? {
    println!("{}", model.id);
}
```
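
To show what fetching pages as needed can look like, here is a minimal synchronous sketch that assumes cursor-based pages and leaves out errors. `Page`, `AutoPager`, and `next_cursor` are hypothetical names, not the SDK’s types:

```rust
use std::collections::VecDeque;

/// Hypothetical page: some items and a cursor if more pages follow
struct Page<T> {
    items: Vec<T>,
    next_cursor: Option<String>,
}

struct AutoPager<T, F> {
    fetch: F,
    buffer: VecDeque<T>,
    cursor: Option<String>,
    done: bool,
}

impl<T, F: FnMut(Option<&str>) -> Page<T>> AutoPager<T, F> {
    fn new(fetch: F) -> Self {
        Self { fetch, buffer: VecDeque::new(), cursor: None, done: false }
    }
}

impl<T, F: FnMut(Option<&str>) -> Page<T>> Iterator for AutoPager<T, F> {
    type Item = T;

    fn next(&mut self) -> Option<T> {
        // Fetch only when the buffer is empty; loop to skip empty pages
        while self.buffer.is_empty() && !self.done {
            let page = (self.fetch)(self.cursor.as_deref());
            self.done = page.next_cursor.is_none();
            self.cursor = page.next_cursor;
            self.buffer.extend(page.items);
        }
        self.buffer.pop_front()
    }
}
```

With this design, a caller that stops reading early never requests the remaining pages.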

## File uploads

Upload a file from disk or from memory, then use its ID in a message:

```rust
// From disk:
let upload = Upload::from_path("report.pdf")
    .await?
    .content_type("application/pdf");
// Or, from memory:
let upload = Upload::from_bytes("Crabs walk sideways.", "notes.txt").content_type("text/plain");

let file = client.files().upload(upload).await?;
let document = DocumentBlockParam::from_file_id(&file.id);
```

## Response headers

Add `with_response()` to a call to get the status, the headers, and the body:

```rust
let response = client.messages().create(params).with_response().await?;
println!("{} {:?}", response.status(), response.headers());
println!("{}", response.into_body().text());
```

## Middleware

Middleware runs your code around each request, for example to log it. For more, see [SDK middleware](https://platform.claude.com/docs/en/cli-sdks-libraries/middleware).

```rust
let log = middleware::from_fn(async |request, next| {
    let response = next.run(request).await?;
    println!("{}", response.status());
    Ok(response)
});
let client = ClientBuilder::from_env().middleware(log).build()?;
```
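
To show how `next.run()` lets code run both before and after a request, here is a synchronous sketch of a middleware chain. `Middleware`, `Next`, and `Log` are hypothetical types:

```rust
use std::cell::RefCell;

/// Hypothetical middleware: takes a request and returns a status code
trait Middleware {
    fn handle(&self, request: &str, next: Next<'_>) -> u16;
}

/// The rest of the chain, ending in the function that sends the request
struct Next<'a> {
    rest: &'a [&'a dyn Middleware],
    send: &'a dyn Fn(&str) -> u16,
}

impl Next<'_> {
    fn run(self, request: &str) -> u16 {
        match self.rest.split_first() {
            // In this sketch, the first middleware in the list is the outermost
            Some((first, rest)) => first.handle(request, Next { rest, send: self.send }),
            None => (self.send)(request),
        }
    }
}

/// Records one line before the request and one line after it
struct Log<'a> {
    name: &'static str,
    lines: &'a RefCell<Vec<String>>,
}

impl Middleware for Log<'_> {
    fn handle(&self, request: &str, next: Next<'_>) -> u16 {
        self.lines.borrow_mut().push(format!("{} before", self.name));
        let status = next.run(request);
        self.lines.borrow_mut().push(format!("{} after {}", self.name, status));
        status
    }
}
```

In this sketch, the request passes through the chain in order, and the response comes back through it in reverse order.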

## Logging

The SDK logs through the [`tracing` crate](https://docs.rs/tracing). To see each request and response, add a subscriber, such as `tracing_subscriber::fmt::init()`, and run your program with `RUST_LOG=anthropic=debug`.

## OpenTelemetry tracing

With the `opentelemetry-0_33` [Cargo feature](https://platform.claude.com/docs/en/cli-sdks-libraries/sdks/rust#cargo-features), the SDK emits a span for each request to the OpenTelemetry tracer provider that your application registers. The [docs.rs reference](https://docs.rs/anthropic) for `telemetry` shows the setup.

## Testing

With the `test-util` [Cargo feature](https://platform.claude.com/docs/en/cli-sdks-libraries/sdks/rust#cargo-features), you can test your code against a mock client. Queue responses on the mock, and check the requests that it recorded:

```rust
use anthropic::{
    transport::mock::MockHttpClient,
    types::messages::{Message, MessageCreateParams, MessageParam, Model},
};

#[tokio::main]
async fn main() -> anthropic::Result<()> {
    let api = MockHttpClient::new();
    api.push_message(Message::mock("Hi!"));

    let question = MessageParam::user("Hello, Claude");
    let params = MessageCreateParams::builder()
        .model(Model::ClaudeOpus5_6)
        .max_tokens(1024)
        .messages([question])
        .build();
    let message = api.client().messages().create(params).await?;

    assert_eq!(message.text(), "Hi!");
    assert_eq!(api.last_request().json()["max_tokens"], 1024);
    Ok(())
}
```

## Beta features

To use a beta API feature, call `client.beta()` with the types in `anthropic::types::beta`, and name the beta with `add_beta()`:

```rust
let question = BetaMessageParam::user("Hello, Claude");
let params = MessageCreateParams::builder()
    .model(Model::ClaudeOpus5_6)
    .max_tokens(1024)
    .messages([question])
    .add_beta(AnthropicBeta::ContextManagement2025_06_27)
    .build();
let message = client.beta().messages().create(params).await?;
```

## Forward compatibility

You can use API features that the SDK has no types for. Send a parameter with `extra_field()`. To read a response field, turn the response into JSON with the `serde_json` crate (`cargo add serde_json`):

```rust
let params = params.extra_field("new_parameter", true);
let message = client.messages().create(params).await?;
let fields = serde_json::to_value(&message)?;
println!("{}", fields["new_field"]); // null if the response has no such field
```

To call an endpoint that the SDK has no method for, use the client’s `get()`, `post()`, and other HTTP methods:

```rust
use serde_json::{Value, json};

let body = json!({ "name": "my-widget" });
let widget: Value = client.post("/v1/widgets").json_body(&body).await?;
```

## Platform integrations

The SDK has a client for each cloud platform. Turn on the platform’s [Cargo feature](https://platform.claude.com/docs/en/cli-sdks-libraries/sdks/rust#cargo-features), and import its module from `anthropic::platforms`:

| Platform | Feature | Module |
| ----- | ----- | ----- |
| [Amazon Bedrock (`bedrock-mantle`)](https://platform.claude.com/docs/en/build-with-claude/claude-in-amazon-bedrock) | `bedrock` | `bedrock_mantle` |
| [Amazon Bedrock (`bedrock-runtime`)](https://platform.claude.com/docs/en/build-with-claude/claude-on-amazon-bedrock-legacy) | `bedrock` | `bedrock` |
| [Claude Platform on AWS](https://platform.claude.com/docs/en/build-with-claude/claude-platform-on-aws) | `aws` | `aws` |
| [Claude Models on Google Cloud (Google managed)](https://platform.claude.com/docs/en/build-with-claude/claude-models-on-google-cloud/google-managed) | `vertex` | `vertex` |
| [Claude Models on Google Cloud (Anthropic managed)](https://platform.claude.com/docs/en/build-with-claude/claude-models-on-google-cloud/anthropic-managed) | `google-cloud` | `google_cloud` |
| [Microsoft Foundry](https://platform.claude.com/docs/en/build-with-claude/claude-in-microsoft-foundry) | `foundry` | `foundry` |

For example, with the `vertex` feature:

```rust
use anthropic::platforms::vertex;

#[tokio::main]
async fn main() -> anthropic::Result<()> {
    let client = vertex::ClientBuilder::from_env()
        .region("global")
        .project("my-project")
        .build()?;
    Ok(())
}
```

## Cargo features

To turn a feature on, run `cargo add anthropic --features <feature>`.

| Feature | What it adds |
| ----- | ----- |
| `admin` | The [Admin API](https://platform.claude.com/docs/en/manage-claude/admin-api) |
| `schemars` | JSON schemas derived from your types, for [tool use](https://platform.claude.com/docs/en/cli-sdks-libraries/sdks/rust#tool-use) and [structured outputs](https://platform.claude.com/docs/en/cli-sdks-libraries/sdks/rust#structured-outputs) |
| `bedrock`, `aws`, `vertex`, `google-cloud`, `foundry` | Clients for [cloud platforms](https://platform.claude.com/docs/en/cli-sdks-libraries/sdks/rust#platform-integrations) |
| `opentelemetry-0_33` | [OpenTelemetry spans](https://platform.claude.com/docs/en/cli-sdks-libraries/sdks/rust#open-telemetry-tracing) |
| `test-util` | A [mock client](https://platform.claude.com/docs/en/cli-sdks-libraries/sdks/rust#testing) for your tests |
| `native-tls` | The system’s TLS library in place of rustls |

The [docs.rs reference](https://docs.rs/anthropic) lists the others.

## Semantic versioning

The SDK follows [SemVer as Cargo defines it](https://doc.rust-lang.org/cargo/reference/semver.html).
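
By default, Cargo treats a newer version as compatible if the leftmost nonzero component is unchanged, so a minor release before 1.0 counts as breaking. This sketch of that rule uses a hypothetical `is_compatible` function, assumes full `major.minor.patch` versions, and ignores pre-releases:

```rust
/// A `(major, minor, patch)` version; pre-release tags aren't modeled
type Version = (u64, u64, u64);

/// Hypothetical check for a default requirement, such as "0.3.1"
fn is_compatible(required: Version, candidate: Version) -> bool {
    let same_series = match required {
        // 0.0.z: only the exact version matches
        (0, 0, _) => candidate == required,
        // 0.y.z: the minor version must match
        (0, minor, _) => candidate.0 == 0 && candidate.1 == minor,
        // x.y.z: the major version must match
        (major, _, _) => candidate.0 == major,
    };
    // Tuples compare component by component, left to right
    same_series && candidate >= required
}
```

For example, a requirement of `0.3.1` accepts `0.3.9` but not `0.4.0`.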

Every request to the Claude API uses an API version. This version of the SDK sends `2026-10-21`.

To ask a question, report a bug, or make a suggestion, [open an issue on GitHub](https://github.com/anthropics/anthropic-sdk-rust/issues).

## Additional resources

* [GitHub repository](https://github.com/anthropics/anthropic-sdk-rust)
* [Reference on docs.rs](https://docs.rs/anthropic)
* [API overview](https://platform.claude.com/docs/en/api/overview)
* [Streaming messages](https://platform.claude.com/docs/en/build-with-claude/streaming)