---
title: TypeScript SDK
url: https://platform.claude.com/docs/en/cli-sdks-libraries/sdks/typescript
description: Install and configure the Anthropic TypeScript SDK for Node.js, Deno, Bun, and browser environments
---

This library provides convenient access to the Claude API from TypeScript or JavaScript.

<Info>
  This page covers what’s specific to the TypeScript SDK. To use Claude’s features, such as tools and structured outputs, see the guides in the [Features overview](https://platform.claude.com/docs/en/build-with-claude/overview). For every API method and parameter, see the [TypeScript API Reference](https://platform.claude.com/docs/en/api/typescript).
</Info>

## Installation

```bash
npm install @anthropic-ai/sdk
```

## Requirements

TypeScript >= 5.0 is supported.

The following runtimes are supported:

* Node.js 20 LTS or later ([non-EOL](https://endoflife.date/nodejs)) versions.
* Deno v1.28.0 or later.
* Bun 1.0 or later.
* Cloudflare Workers.
* Vercel Edge Runtime.
* Jest 28 or later with the `"node"` environment (`"jsdom"` is not supported at this time).
* Nitro v2.6 or later.
* Web browsers: disabled by default to avoid exposing your API credentials (see [Browser usage](https://platform.claude.com/docs/en/cli-sdks-libraries/sdks/typescript#runtime-support)).

React Native is not supported at this time.

If you are interested in other runtime environments, open or upvote an issue on the [GitHub repository](https://github.com/anthropics/anthropic-sdk-typescript).

## Usage

```typescript
import Anthropic from "@anthropic-ai/sdk";

const client = new Anthropic({
  apiKey: process.env["ANTHROPIC_API_KEY"] // This is the default and can be omitted
});

const message = await client.messages.create({
  max_tokens: 1024,
  messages: [{ role: "user", content: "Hello, Claude" }],
  model: "claude-opus-5-6"
});

for (const block of message.content) {
  if (block.type === "text") {
    console.log(block.text);
  }
}
```

For authentication options, including Workload Identity Federation, see [Authentication](https://platform.claude.com/docs/en/manage-claude/authentication). If your API key is a [personal or service account key](https://platform.claude.com/docs/en/manage-claude/api-keys#key-types) scoped to the organization, set the workspace ID in the `anthropic-workspace-id` request header. For this SDK’s per-request option, see [Select a workspace](https://platform.claude.com/docs/en/manage-claude/api-keys#select-a-workspace) on the Developer API keys page.
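
One generic way to send that header is the `headers` request option. The following is a minimal sketch in which the `workspaceOptions` helper and the workspace ID value are hypothetical:

```typescript
// Hypothetical helper: builds request options that carry the workspace header.
function workspaceOptions(workspaceId: string): { headers: Record<string, string> } {
  return { headers: { "anthropic-workspace-id": workspaceId } };
}

// Placeholder value: replace it with your own workspace ID.
const workspaceRequestOptions = workspaceOptions("your-workspace-id");
```

You would pass the result as the last argument, as in `client.messages.create(params, workspaceRequestOptions)`.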

## Request and response types

This library includes TypeScript definitions for all request parameters and response fields. You can import and use them as follows:

```typescript
import Anthropic from "@anthropic-ai/sdk";

const client = new Anthropic({
  apiKey: process.env["ANTHROPIC_API_KEY"] // This is the default and can be omitted
});

const params: Anthropic.MessageCreateParams = {
  max_tokens: 1024,
  messages: [{ role: "user", content: "Hello, Claude" }],
  model: "claude-opus-5-6"
};
const message: Anthropic.Message = await client.messages.create(params);
```

Documentation for each method, request parameter, and response field is available in docstrings and appears on hover in most modern editors.

## Counting tokens

The `usage` response property reports the exact token usage for a request:

```typescript
import Anthropic from "@anthropic-ai/sdk";

const client = new Anthropic();

const message = await client.messages.create({
  max_tokens: 1024,
  messages: [{ role: "user", content: "Hello, Claude" }],
  model: "claude-opus-5-6"
});
console.log(message.usage);
// { input_tokens: 25, output_tokens: 13 }
```
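
Because `usage` is reported per request, you can add the values together to track a total across several calls. This minimal sketch uses a hypothetical `sumUsage` helper and a `TokenUsage` stand-in type that covers only the two fields shown, with made-up sample values:

```typescript
// Stand-in type (assumption): only the two fields used here, not the full `usage` object.
interface TokenUsage {
  input_tokens: number;
  output_tokens: number;
}

// Hypothetical helper: adds up the usage of several responses.
function sumUsage(usages: TokenUsage[]): TokenUsage {
  return usages.reduce(
    (total, usage) => ({
      input_tokens: total.input_tokens + usage.input_tokens,
      output_tokens: total.output_tokens + usage.output_tokens
    }),
    { input_tokens: 0, output_tokens: 0 }
  );
}

// Sample values for illustration only.
const totalUsage = sumUsage([
  { input_tokens: 25, output_tokens: 13 },
  { input_tokens: 40, output_tokens: 7 }
]);
console.log(totalUsage); // { input_tokens: 65, output_tokens: 20 }
```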

## Streaming responses

The SDK supports streaming responses using Server-Sent Events (SSE).

```typescript
import Anthropic from "@anthropic-ai/sdk";

const client = new Anthropic();

const stream = await client.messages.create({
  max_tokens: 1024,
  messages: [{ role: "user", content: "Hello, Claude" }],
  model: "claude-opus-5-6",
  stream: true
});
for await (const messageStreamEvent of stream) {
  console.log(messageStreamEvent.type);
}
```

To cancel a stream, `break` from the loop or call `stream.controller.abort()`.
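
For example, you might stop reading once enough text has arrived. In this minimal sketch, `readUpTo` is a hypothetical helper and `StreamEvent` is a simplified stand-in for the SDK’s event type that covers only two kinds of event:

```typescript
// Simplified stand-in (assumption) for the SDK's stream event type.
type StreamEvent =
  | { type: "content_block_delta"; delta: { type: "text_delta"; text: string } }
  | { type: "message_stop" };

// Hypothetical helper: collects text until at least `maxChars` characters have arrived.
async function readUpTo(stream: AsyncIterable<StreamEvent>, maxChars: number): Promise<string> {
  let text = "";
  for await (const streamEvent of stream) {
    if (streamEvent.type === "content_block_delta" && streamEvent.delta.type === "text_delta") {
      text += streamEvent.delta.text;
      if (text.length >= maxChars) {
        break; // Leaving the loop early closes the iterator, which cancels the stream.
      }
    }
  }
  return text;
}
```

The result can be slightly longer than `maxChars` because the helper keeps the last delta whole. In real code, replace `StreamEvent` with the SDK’s own event type.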

## Streaming helpers

This library provides helpers for streaming messages. For example:

```typescript
import Anthropic from "@anthropic-ai/sdk";

const anthropic = new Anthropic();

const stream = anthropic.messages
  .stream({
    model: "claude-opus-5-6",
    max_tokens: 1024,
    messages: [
      {
        role: "user",
        content: "Say hello there!"
      }
    ]
  })
  .on("text", (text) => {
    console.log(text);
  });

const message = await stream.finalMessage();
console.log(message);
```

Streaming with `client.messages.stream(...)` gives you helpers such as event handlers and accumulation of the events into a final message.

Alternatively, `client.messages.create({ ..., stream: true })` returns only an async iterable of the events in the stream. It uses less memory because it doesn’t build up a final message object for you.

## Tool helpers

This SDK provides helpers for creating and running tools in the Messages API. Describe a tool’s input with a Zod schema or a JSON Schema, then run the tools with the `client.beta.messages.toolRunner()` method. This method passes the inputs that the model generates to the right tool and passes the result back to the model.

For more details on tool use, see [Tool use with Claude](https://platform.claude.com/docs/en/agents-and-tools/tool-use/overview). To run the browser use tool or the computer use tool with this SDK, see [Browser and computer use with the SDK toolsets](https://platform.claude.com/docs/en/agents-and-tools/tool-use/browser-use-sdk).

```typescript
import Anthropic from "@anthropic-ai/sdk";
import { betaZodTool } from "@anthropic-ai/sdk/helpers/beta/zod";
import { z } from "zod";

const anthropic = new Anthropic();

const weatherTool = betaZodTool({
  name: "get_weather",
  inputSchema: z.object({
    location: z.string()
  }),
  description: "Get the current weather in a given location",
  run: (input) => {
    return `The weather in ${input.location} is foggy and 60°F`;
  }
});

const finalMessage = await anthropic.beta.messages.toolRunner({
  model: "claude-opus-5-6",
  max_tokens: 1000,
  messages: [{ role: "user", content: "What is the weather in San Francisco?" }],
  tools: [weatherTool]
});

console.log(finalMessage.content);
```

### Tool errors

To report an error from a tool back to the model, throw a `ToolError` from the `run` function. Pass it a string or text blocks because the API rejects an error result with any other content:

```typescript
import { betaZodTool } from "@anthropic-ai/sdk/helpers/beta/zod";
import { ToolError } from "@anthropic-ai/sdk/resources/beta/messages";
import { z } from "zod";

// `isValidUrl` and `takeScreenshot` are placeholders for your own functions.
const screenshotTool = betaZodTool({
  name: "take_screenshot",
  inputSchema: z.object({ url: z.string() }),
  description: "Take a screenshot of a webpage",
  run: async (input) => {
    if (!isValidUrl(input.url)) {
      throw new ToolError(`Invalid URL: ${input.url}`);
    }
    const result = await takeScreenshot(input.url);
    if (result.error) {
      throw new ToolError(`Failed to load page: ${result.error}`);
    }
    return [
      {
        type: "image",
        source: { type: "base64", data: result.screenshot, media_type: "image/png" }
      }
    ];
  }
});
```

If `run` throws a plain `Error`, the SDK converts its message to a text content block.

To show the model an image of a failure, return the image from `run` instead of throwing an error.

## Tool use

This SDK supports tool use, also known as function calling. For more details, see [Tool use with Claude](https://platform.claude.com/docs/en/agents-and-tools/tool-use/overview).
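
If you don’t use the tool helpers, your code turns each `tool_use` block into a `tool_result` block. The following is a minimal sketch of that step, not the SDK’s implementation. The `runToolCalls` helper is hypothetical, and the block types are simplified stand-ins for the SDK’s types:

```typescript
// Simplified stand-ins (assumptions) for the SDK's content block types.
type TextBlock = { type: "text"; text: string };
type ToolUseBlock = { type: "tool_use"; id: string; name: string; input: unknown };
type ToolResultBlock = {
  type: "tool_result";
  tool_use_id: string;
  content: string;
  is_error?: boolean;
};
type ToolHandler = (input: unknown) => string | Promise<string>;

// Hypothetical helper: runs every requested tool and returns one result per call.
async function runToolCalls(
  content: (TextBlock | ToolUseBlock)[],
  handlers: Map<string, ToolHandler>
): Promise<ToolResultBlock[]> {
  const results: ToolResultBlock[] = [];
  for (const block of content) {
    if (block.type !== "tool_use") continue;
    try {
      const handler = handlers.get(block.name);
      if (!handler) throw new Error(`Unknown tool: ${block.name}`);
      const output = await handler(block.input);
      results.push({ type: "tool_result", tool_use_id: block.id, content: output });
    } catch (err) {
      // Report the failure to the model as text instead of ending the conversation.
      const message = err instanceof Error ? err.message : String(err);
      results.push({ type: "tool_result", tool_use_id: block.id, content: message, is_error: true });
    }
  }
  return results;
}
```

You would then send the assistant message back unchanged, followed by a `user` message whose content is the array of results.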

## MCP helpers

This SDK provides helpers for integrating with [Model Context Protocol (MCP)](https://modelcontextprotocol.io/) servers. These helpers convert MCP types to Claude API types, reducing boilerplate when working with MCP tools, prompts, and resources.

<Tip>
  The Claude API also supports an [`mcp_servers` parameter](https://platform.claude.com/docs/en/agents-and-tools/mcp-connector) that lets Claude connect directly to remote MCP servers. Use `mcp_servers` when you have remote servers accessible by URL and only need tool support. Use the MCP helpers when you need local MCP servers, prompts, resources, or more control over the MCP connection.
</Tip>

```typescript
import Anthropic from "@anthropic-ai/sdk";
import {
  mcpTools,
  mcpMessages,
  mcpResourceToContent,
  mcpResourceToFile
} from "@anthropic-ai/sdk/helpers/beta/mcp";
import { Client } from "@modelcontextprotocol/sdk/client/index.js";
import { StdioClientTransport } from "@modelcontextprotocol/sdk/client/stdio.js";

const anthropic = new Anthropic();

// Connect to an MCP server
const transport = new StdioClientTransport({ command: "mcp-server", args: [] });
const mcpClient = new Client({ name: "my-client", version: "1.0.0" });
await mcpClient.connect(transport);

// Use MCP prompts
const { messages } = await mcpClient.getPrompt({ name: "my-prompt" });
const response = await anthropic.beta.messages.create({
  model: "claude-opus-5-6",
  max_tokens: 1024,
  messages: mcpMessages(messages)
});
console.log(response.content);

// Use MCP tools with toolRunner
const { tools } = await mcpClient.listTools();
const finalMessage = await anthropic.beta.messages.toolRunner({
  model: "claude-opus-5-6",
  max_tokens: 1024,
  messages: [{ role: "user", content: "Use the available tools" }],
  tools: mcpTools(tools, mcpClient)
});
console.log(finalMessage.content);

// Use MCP resources as content
const resource = await mcpClient.readResource({ uri: "file:///path/to/doc.txt" });
await anthropic.beta.messages.create({
  model: "claude-opus-5-6",
  max_tokens: 1024,
  messages: [
    {
      role: "user",
      content: [
        mcpResourceToContent(resource),
        { type: "text", text: "Summarize this document" }
      ]
    }
  ]
});

// Upload MCP resources as files
const fileResource = await mcpClient.readResource({ uri: "file:///path/to/data.json" });
await anthropic.files.upload({ file: mcpResourceToFile(fileResource) });
```

### MCP error handling

`mcpMessages()` and `mcpResourceToContent()` throw `UnsupportedMCPValueError` if the Claude API doesn’t support a value, such as a resource link or an unsupported MIME type. If a tool from `mcpTools()` returns such a value, `toolRunner()` sends Claude a tool result with `is_error: true` instead. `mcpResourceToFile()` accepts any MIME type.
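
When you convert several resources, you might skip the unsupported ones instead of failing on the first. This minimal sketch uses a hypothetical `convertSupported` helper and a local stand-in for the error class so that it runs on its own:

```typescript
// Local stand-in (assumption): in real code, import the SDK's class instead.
class UnsupportedMCPValueError extends Error {}

// Hypothetical helper: converts what it can and collects the unsupported items.
function convertSupported<In, Out>(
  items: In[],
  convert: (item: In) => Out
): { converted: Out[]; skipped: In[] } {
  const converted: Out[] = [];
  const skipped: In[] = [];
  for (const item of items) {
    try {
      converted.push(convert(item));
    } catch (err) {
      // Rethrow anything else so that unrelated bugs aren't hidden.
      if (!(err instanceof UnsupportedMCPValueError)) throw err;
      skipped.push(item);
    }
  }
  return { converted, skipped };
}
```

With the real error class in place, you would call it as `convertSupported(resources, mcpResourceToContent)`.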

## Message batches

This SDK supports [Batch processing](https://platform.claude.com/docs/en/build-with-claude/batch-processing) under the `client.messages.batches` namespace.

### Creating a batch

To create a batch, pass an array of requests. Each request has a `custom_id` identifier and the same request `params` as the standard Messages API:

```typescript
import Anthropic from "@anthropic-ai/sdk";

const client = new Anthropic();

const batch = await client.messages.batches.create({
  requests: [
    {
      custom_id: "my-first-request",
      params: {
        model: "claude-opus-5-6",
        max_tokens: 1024,
        messages: [{ role: "user", content: "Hello, world" }]
      }
    },
    {
      custom_id: "my-second-request",
      params: {
        model: "claude-opus-5-6",
        max_tokens: 1024,
        messages: [{ role: "user", content: "Hi again, friend" }]
      }
    }
  ]
});
```

### Getting results from a batch

When a Message Batch has finished processing (`.processing_status === 'ended'`), you can access the results with `.batches.results()`:

```typescript
const results = await client.messages.batches.results(batch.id);
for await (const entry of results) {
  if (entry.result.type === "succeeded") {
    console.log(entry.result.message.content);
  }
}
```
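
One way to wait for that status is to poll the batch. This is a minimal sketch: the `waitForBatch` helper is hypothetical, and the 60-second default interval is an arbitrary choice:

```typescript
// Hypothetical helper: calls `retrieve` until the batch reports that it has ended.
async function waitForBatch<T extends { processing_status: string }>(
  retrieve: () => Promise<T>,
  intervalMs = 60 * 1000 // Assumed polling interval
): Promise<T> {
  let current = await retrieve();
  while (current.processing_status !== "ended") {
    await new Promise((resolve) => setTimeout(resolve, intervalMs));
    current = await retrieve();
  }
  return current;
}
```

You would call `await waitForBatch(() => client.messages.batches.retrieve(batch.id))` before reading the results.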

## File uploads

You can pass request parameters that correspond to file uploads in any of these forms:

* a `File`
* a `Response` from the built-in `fetch`
* an `fs.ReadStream`
* the return value of the `toFile` helper

For a `File` or a `Response` that you pass directly, the SDK sends the content type that the object already has. It sends an upload that has no type, such as a stream, as `application/octet-stream`. To choose the type yourself, set `type` in `toFile()` or `new File()`, as most uploads in this example do:

```typescript
import fs from "node:fs";
import Anthropic, { toFile } from "@anthropic-ai/sdk";

const client = new Anthropic();

// If you have access to Node `fs`, use `fs.createReadStream()`:
await client.files.upload({
  file: await toFile(fs.createReadStream("/path/to/file"), undefined, {
    type: "application/json"
  })
});

// Or if you have the web `File` API you can pass a `File` instance:
await client.files.upload({
  file: new File(["my bytes"], "file.txt", { type: "text/plain" })
});

// You can also pass a `fetch` `Response`:
await client.files.upload({
  file: await fetch("https://somesite/file")
});

// Or wrap a `Buffer` / `Uint8Array` with `toFile()`:
await client.files.upload({
  file: await toFile(Buffer.from("my bytes"), "file", { type: "text/plain" })
});
await client.files.upload({
  file: await toFile(new Uint8Array([0, 1, 2]), "file", { type: "text/plain" })
});
```

## Handling errors

The SDK throws a subclass of `Anthropic.APIError` when it can’t connect to the API or when the API returns an error response (4xx or 5xx). [SDK error types](https://platform.claude.com/docs/en/api/errors#sdk-error-types) lists the classes, and [Handle errors](https://platform.claude.com/docs/en/api/handle-errors) shows how to catch them.

The error’s `status` and `headers` properties hold the response’s status and headers (for example, `err.headers?.get("retry-after")`). Both are `undefined` if there was no response.

Two errors don’t come from a failed connection or an error response. A check for `APIError` matches the first but not the second:

* **`APIUserAbortError`:** You aborted a request with the `signal` request option (an `AbortSignal`) or called `abort()` on a [`client.messages.stream()` stream](https://platform.claude.com/docs/en/cli-sdks-libraries/sdks/typescript#streaming-helpers).
* **`AnthropicError`:** The SDK itself failed. For example, it refused a long non-streaming request (see [Long requests](https://platform.claude.com/docs/en/cli-sdks-libraries/sdks/typescript#long-requests)). `AnthropicError` is the parent class of `APIError`.
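
Because these classes inherit from one another, check the most specific class first. This minimal sketch uses local stand-in classes that mirror the hierarchy described here, and the `describeError` helper is hypothetical:

```typescript
// Local stand-ins (assumptions) that mirror only the inheritance of the SDK's classes.
class AnthropicError extends Error {}
class APIError extends AnthropicError {
  status: number | undefined;
  constructor(message: string, status?: number) {
    super(message);
    this.status = status;
  }
}
class APIUserAbortError extends APIError {}

// Hypothetical helper: tests from the most specific class to the least specific.
function describeError(err: unknown): string {
  if (err instanceof APIUserAbortError) return "aborted by the caller";
  if (err instanceof APIError) {
    // `status` is undefined when there was no response.
    return err.status === undefined ? "no response" : `API error ${err.status}`;
  }
  if (err instanceof AnthropicError) return "SDK error";
  return "unrelated error";
}

console.log(describeError(new APIError("rate limited", 429))); // API error 429
console.log(describeError(new APIUserAbortError("aborted"))); // aborted by the caller
```

If the `APIError` check came first, it would also match `APIUserAbortError` and report an abort as a failed connection.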

## Request IDs

Most methods, such as `client.messages.create()`, return an object with a `_request_id` property. The SDK sets it from the `request-id` response header. Include it when you report a request to Anthropic.

```typescript
import Anthropic from "@anthropic-ai/sdk";

const client = new Anthropic();

const message = await client.messages.create({
  max_tokens: 1024,
  messages: [{ role: "user", content: "Hello, Claude" }],
  model: "claude-opus-5-6"
});
console.log(message._request_id); // req_018EeWyXxfu5pfWkrYcMdjWG
```

Read `_request_id` on the top-level object. Nested objects and messages built from a stream don’t have it. For a stream from `client.messages.stream()`, read `stream.request_id` in a `text` event handler or after `await stream.finalMessage()`. For `stream: true`, errors, and other results, see the [Request ID](https://platform.claude.com/docs/en/api/errors#request-id) section of the API errors page.
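
For the streaming case, the order matters: read the ID in a `text` event handler or after `await stream.finalMessage()`. In this minimal sketch, `finalMessageWithRequestId` is a hypothetical helper and `StreamLike` is a stand-in that lists only the two members it uses:

```typescript
// Stand-in (assumption) for the object that `client.messages.stream()` returns.
interface StreamLike<M> {
  readonly request_id: string | null | undefined;
  finalMessage(): Promise<M>;
}

// Hypothetical helper: returns the message together with the stream's request ID.
async function finalMessageWithRequestId<M>(stream: StreamLike<M>) {
  const message = await stream.finalMessage();
  // Read the ID after `await stream.finalMessage()`.
  return { message, requestId: stream.request_id };
}
```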

## Retries

By default, the SDK retries certain errors up to two times (three attempts in all). It retries connection errors, timeouts, 408 Request Timeout, 409 Conflict, 429 Too Many Requests, and 5xx server errors.

If a response has an `x-should-retry` header (`true` or `false`), the SDK follows it instead of the status. Between attempts, the SDK waits as long as the `retry-after` header says, or it uses a short exponential backoff.
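
For responses that have a status, these rules can be sketched as two small functions. This is an illustration rather than the SDK’s code: both function names are hypothetical, the 0.5-second base and 8-second cap are assumed values, and the sketch reads `retry-after` only as a number of seconds:

```typescript
// Hypothetical: decides whether a response should be retried.
function shouldRetry(status: number, shouldRetryHeader: string | null): boolean {
  // `x-should-retry` takes precedence over the status.
  if (shouldRetryHeader === "true") return true;
  if (shouldRetryHeader === "false") return false;
  return status === 408 || status === 409 || status === 429 || status >= 500;
}

// Hypothetical: how long to wait before a retry. `retryIndex` starts at 0.
function retryDelayMs(retryIndex: number, retryAfter: string | null): number {
  const seconds = retryAfter ? Number(retryAfter) : NaN;
  if (Number.isFinite(seconds) && seconds >= 0) return seconds * 1000;
  // Assumed constants: 500 ms base, doubled on each retry, capped at 8 seconds.
  return Math.min(500 * 2 ** retryIndex, 8000);
}

console.log(shouldRetry(429, null)); // true
console.log(shouldRetry(500, "false")); // false
console.log(retryDelayMs(1, null)); // 1000
console.log(retryDelayMs(1, "3")); // 3000
```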

Use the `maxRetries` option to configure or disable retries:

```typescript
import Anthropic from "@anthropic-ai/sdk";

// Configure the default for all requests:
const client = new Anthropic({
  maxRetries: 0 // default is 2
});

// Or, configure per-request:
await client.messages.create(
  {
    max_tokens: 1024,
    messages: [{ role: "user", content: "Hello, Claude" }],
    model: "claude-opus-5-6"
  },
  { maxRetries: 5 }
);
```

## Timeouts

By default, requests time out after 10 minutes. You can configure this with a `timeout` option:

```typescript
import Anthropic from "@anthropic-ai/sdk";

// Configure the default for all requests:
const client = new Anthropic({
  timeout: 60 * 1000 // 1 minute for each attempt
});

// Override per-request:
await client.messages.create(
  {
    max_tokens: 1024,
    messages: [{ role: "user", content: "Hello, Claude" }],
    model: "claude-opus-5-6"
  },
  { timeout: 120 * 1000 }
);
```

The `timeout` option takes milliseconds and limits how long each attempt can take. What that covers depends on the request:

* **Non-streaming request:** The API sends the headers when the response is complete, so the limit covers the whole time that Claude takes to respond. The limit also covers reading the response body.
* **Streaming request or file download:** The limit covers only the wait for the response headers. It doesn’t end a stream that has started. To cancel a stream, see the [Streaming responses](https://platform.claude.com/docs/en/cli-sdks-libraries/sdks/typescript#streaming-responses) section.

If an attempt exceeds `timeout`, the SDK [retries the request](https://platform.claude.com/docs/en/cli-sdks-libraries/sdks/typescript#retries), twice by default. If the last attempt also times out, the SDK throws an `APIConnectionTimeoutError`, which is a subclass of `APIConnectionError`.
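
Because the limit applies to each attempt, a call can run for several times the `timeout` value before it throws. This rough sketch of the arithmetic uses a hypothetical `maxAttemptTimeMs` helper and ignores the waits between attempts:

```typescript
// Hypothetical helper: time spent if every attempt times out, excluding backoff waits.
function maxAttemptTimeMs(timeoutMs: number, maxRetries = 2): number {
  const attempts = maxRetries + 1; // The first attempt plus the retries
  return timeoutMs * attempts;
}

console.log(maxAttemptTimeMs(60 * 1000)); // 180000 (3 minutes)
console.log(maxAttemptTimeMs(60 * 1000, 0)); // 60000 (1 minute)
```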

Setting `timeout` also turns off the SDK’s check for [long requests](https://platform.claude.com/docs/en/cli-sdks-libraries/sdks/typescript#long-requests).

By default, a stream that has started fails after 5 minutes with no data. To change that limit, set `streamIdleTimeout` (in milliseconds, or `null` for no limit) on the client or a request.

On Node.js, `fetch` has its own 5-minute limit, so this example raises both limits:

```typescript
import Anthropic from "@anthropic-ai/sdk";
import { Agent } from "undici"; // version 7

const client = new Anthropic({
  streamIdleTimeout: 15 * 60 * 1000, // 15 minutes
  fetchOptions: { dispatcher: new Agent({ bodyTimeout: 15 * 60 * 1000 }) } // Node's own limit
});
```

## Long requests

<Warning>
  Consider using the [streaming Messages API](https://platform.claude.com/docs/en/cli-sdks-libraries/sdks/typescript#streaming-responses) for longer-running requests.
</Warning>

Avoid setting a large `max_tokens` value without using streaming. Some networks might drop idle connections after a certain period of time, which can cause the request to fail or [time out](https://platform.claude.com/docs/en/cli-sdks-libraries/sdks/typescript#timeouts) without receiving a response from Anthropic.

The SDK uses `max_tokens` to estimate how long a non-streaming Messages request could take. If `max_tokens` is greater than 21,333, the estimate is over 10 minutes. The SDK then throws an `AnthropicError` and doesn’t send the request. To avoid the error, do one of the following:

* **Stream the response (recommended):** To get the complete message, call `client.messages.stream()` and then `finalMessage()` (see the [Streaming helpers](https://platform.claude.com/docs/en/cli-sdks-libraries/sdks/typescript#streaming-helpers) section). To read the events yourself, pass `stream: true` instead.
* **Lower `max_tokens`:** Use 21,333 or less.
* **Set a timeout:** Any `timeout` value, on the client or the request, turns off the check. Choose this only if you can’t stream or lower `max_tokens`.
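
The 21,333 threshold is consistent with a linear estimate of 128,000 tokens per hour, since 128,000 × 10 / 60 is about 21,333. This minimal sketch treats that rate as an assumption inferred from the threshold, and both function names are hypothetical:

```typescript
// Assumption: a rate inferred from the 21,333-token threshold.
const ASSUMED_TOKENS_PER_HOUR = 128000;

// Hypothetical helper: estimated duration of a non-streaming request, in minutes.
function estimateMinutes(maxTokens: number): number {
  return (60 * maxTokens) / ASSUMED_TOKENS_PER_HOUR;
}

// Hypothetical helper: true when the estimate is over 10 minutes.
function needsStreaming(maxTokens: number): boolean {
  return estimateMinutes(maxTokens) > 10;
}

console.log(needsStreaming(21333)); // false
console.log(needsStreaming(21334)); // true
```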

## Auto-pagination

List methods in the Claude API are paginated. You can use the `for await ... of` syntax to iterate through items across all pages:

```typescript
import Anthropic from "@anthropic-ai/sdk";

const client = new Anthropic();

async function fetchAllMessageBatches() {
  const allMessageBatches = [];
  // Automatically fetches more pages as needed.
  for await (const messageBatch of client.messages.batches.list({ limit: 20 })) {
    allMessageBatches.push(messageBatch);
  }
  return allMessageBatches;
}
```

Alternatively, you can request a single page at a time:

```typescript
let page = await client.messages.batches.list({ limit: 20 });
for (const messageBatch of page.data) {
  console.log(messageBatch);
}

// Convenience methods are provided for manually paginating:
while (page.hasNextPage()) {
  page = await page.getNextPage();
  // ...
}
```

## Default headers

The SDK automatically sends the `anthropic-version` header set to the API version for this major version of the SDK (see [Semantic versioning](https://platform.claude.com/docs/en/cli-sdks-libraries/sdks/typescript#semantic-versioning)).

You can override it for a single request with the `headers` request option.

Overriding it might result in incorrect types and other unexpected or undefined behavior in the SDK.

```typescript
import Anthropic from "@anthropic-ai/sdk";

const client = new Anthropic();

const message = await client.messages.create(
  {
    max_tokens: 1024,
    messages: [{ role: "user", content: "Hello, Claude" }],
    model: "claude-opus-5-6"
  },
  { headers: { "anthropic-version": "My-Custom-Value" } }
);
```

## Advanced usage

### Accessing raw Response data (for example, headers)

Most methods return a promise (an `APIPromise`). To get the raw `Response` from `fetch()`, call one of these methods on it:

* **`.asResponse()`:** Returns as soon as the headers of a successful response arrive. It doesn’t read the body, so you can write custom parsing or streaming logic.
* **`.withResponse()`:** Returns the raw `Response` along with the parsed data. Before it returns, it reads and parses the body, except for `stream: true` or a file download, where `data` is the unread stream or `Response`.

```typescript
import Anthropic from "@anthropic-ai/sdk";

const client = new Anthropic();

const response = await client.messages
  .create({
    max_tokens: 1024,
    messages: [{ role: "user", content: "Hello, Claude" }],
    model: "claude-opus-5-6"
  })
  .asResponse();
console.log(response.headers.get("X-My-Header"));
console.log(response.statusText); // access the underlying Response object

const { data: message, response: raw } = await client.messages
  .create({
    max_tokens: 1024,
    messages: [{ role: "user", content: "Hello, Claude" }],
    model: "claude-opus-5-6"
  })
  .withResponse();
console.log(raw.headers.get("X-My-Header"));
console.log(message.content);
```

For an error status, both methods throw an `APIError`.

Helpers such as `client.messages.stream()` and `client.beta.messages.toolRunner()` don’t return an `APIPromise`, so you can’t call `.asResponse()` on them. To read the response headers of `client.messages.stream()`, call `.withResponse()` on the stream. For `client.beta.messages.toolRunner()`, use [SDK middleware](https://platform.claude.com/docs/en/cli-sdks-libraries/middleware).

### Logging

<Warning>
  All log messages are intended for debugging only. The format and content of log messages may change between releases.
</Warning>

#### Log levels

You can configure the log level in two ways:

1. Through the `ANTHROPIC_LOG` environment variable
2. Through the `logLevel` client option (overrides the environment variable if set)

```typescript
import Anthropic from "@anthropic-ai/sdk";

const client = new Anthropic({
  logLevel: "debug" // Show all log messages
});
```

Available log levels, from most to least verbose:

* `'debug'` - Show debug messages, info, warnings, and errors
* `'info'` - Show info messages, warnings, and errors
* `'warn'` - Show warnings and errors (default)
* `'error'` - Show only errors
* `'off'` - Show no log messages

At the `'debug'` level, the SDK logs HTTP requests and responses, including headers and most bodies. It doesn’t log these bodies:

* File uploads and downloads
* Streamed responses, except an event that the SDK can’t parse
* Error responses that the SDK retries

The SDK redacts some authentication-related headers, such as `authorization` and `x-api-key`, but sensitive data in request and response bodies might still be visible.

Deprecation warnings can appear at any level, including `'off'`. The SDK uses `console.warn` for its warnings about a deprecated model or `thinking` setting, even if you set a custom logger.

#### Custom logger

By default, this library logs to `globalThis.console`. You can also provide a custom logger. Most logging libraries are supported, including [pino](https://www.npmjs.com/package/pino), [winston](https://www.npmjs.com/package/winston), [bunyan](https://www.npmjs.com/package/bunyan), [consola](https://www.npmjs.com/package/consola), [signale](https://www.npmjs.com/package/signale), and [@std/log](https://jsr.io/@std/log). If your logger doesn’t work, open an issue.

The `logLevel` option still filters the messages that the SDK sends to your logger, and the logger’s own level can hide more.

Whether you see headers and bodies depends on the logger:

* **Some loggers, such as pino:** They print only the message text.
* **The default logger:** It prints headers and bodies, but Node.js and Bun shorten nested values. For example, `messages` shows as `[Array]`.

```typescript
import Anthropic from "@anthropic-ai/sdk";
import pino from "pino";

const logger = pino({ level: "debug" }); // The default level, "info", hides debug messages

const client = new Anthropic({
  logger: logger.child({ name: "Anthropic" }),
  logLevel: "debug" // Send all messages to pino
});
```
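
To see nested values in full, you could write a small logger of your own. This minimal sketch assumes that a logger is an object with `debug`, `info`, `warn`, and `error` methods that take a message followed by extra values. The `createJsonLogger` and `formatValue` helpers are hypothetical:

```typescript
// Assumed shape of each logger method.
type LogFn = (message: string, ...rest: unknown[]) => void;

// Hypothetical helper: serializes a value without shortening nested data.
function formatValue(value: unknown): string {
  if (value instanceof Error) return value.message;
  try {
    return JSON.stringify(value) ?? String(value);
  } catch {
    return String(value); // For example, circular references
  }
}

// Hypothetical helper: writes one line per log message.
function createJsonLogger(write: (line: string) => void = console.log) {
  const at =
    (level: string): LogFn =>
    (message, ...rest) =>
      write([level, message, ...rest.map(formatValue)].join(" "));
  return { debug: at("DEBUG"), info: at("INFO"), warn: at("WARN"), error: at("ERROR") };
}

createJsonLogger().debug("request", { messages: [{ role: "user" }] });
// DEBUG request {"messages":[{"role":"user"}]}
```

You would pass it as `logger: createJsonLogger()`. Full bodies can contain sensitive data, so keep this output out of shared logs.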

### OpenTelemetry tracing

When your application registers an OpenTelemetry tracer provider, the SDK emits a span for each request that it sends. To send the spans to your observability platform, see [Set up OpenTelemetry with the Anthropic SDK](https://platform.claude.com/docs/en/manage-claude/opentelemetry/sdk).

### Making custom/undocumented requests

This library is typed for convenient access to the documented API, but you can also use it to access undocumented endpoints, parameters, or response properties.

#### Undocumented endpoints

To make requests to undocumented endpoints, use `client.get`, `client.post`, and the methods for other HTTP verbs. These requests respect client options such as retries.

```typescript
await client.post("/some/path", {
  body: { some_prop: "foo" },
  query: { some_query_arg: "bar" }
});
```

#### Undocumented request parameters

To make requests using undocumented parameters, you can use `// @ts-expect-error` on the undocumented parameter. This library doesn’t validate at runtime that the request matches the type.

```typescript
await client.messages.create({
  // ...
  // @ts-expect-error baz is not yet public
  baz: "undocumented option"
});
```

Extra parameters usually go in the query of a `GET` request or in the body of a `POST` request. The SDK silently drops them on `DELETE` requests and on calls with no query or body parameters of their own, such as `client.messages.batches.retrieve()`.

For those calls, pass the `query` or `body` request option as the last argument, as in `client.messages.batches.retrieve(id, {}, { query: { baz: "value" } })`. `query` replaces any query parameters that the method sends, so include them too. `body` replaces the whole body, so on `client.messages.create()` it drops `model` and `messages`. To add headers, use the `headers` option.
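
Because these options replace values instead of merging them, one approach is to spread the original parameters in first. In this minimal sketch, the `queryWithExtras` helper is hypothetical and `baz` is the same placeholder parameter:

```typescript
// Hypothetical helper: keeps the method's own query parameters and adds the extra ones.
function queryWithExtras(params: object, extras: Record<string, unknown>) {
  return { query: { ...params, ...extras } as Record<string, unknown> };
}

const listParams = { limit: 20 };
const listOptions = queryWithExtras(listParams, { baz: "value" }); // `baz` is a placeholder
console.log(listOptions.query); // { limit: 20, baz: 'value' }
```

The same pattern applies to `body`: spread the full request parameters before you add the extra fields.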

#### Undocumented response properties

To access undocumented response properties, use `// @ts-expect-error` on the response object or cast it to the required type. The SDK doesn’t validate or strip extra properties from the API’s response.
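
A cast doesn’t check anything at runtime, so it can help to verify the value’s type as well. This minimal sketch uses a hypothetical `readStringProperty` helper and a placeholder property named `baz`:

```typescript
// Hypothetical helper: returns the property only if it exists and is a string.
function readStringProperty(obj: object, key: string): string | undefined {
  const value = (obj as Record<string, unknown>)[key];
  return typeof value === "string" ? value : undefined;
}

// Sample object standing in for a response; `baz` is a placeholder property.
const sampleResponse = { type: "message", baz: "undocumented value" };
console.log(readStringProperty(sampleResponse, "baz")); // undocumented value
console.log(readStringProperty(sampleResponse, "missing")); // undefined
```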

### Customizing the fetch client

By default, this library requires a global `fetch` function to be defined.

If you want to use a different `fetch` function, you can either polyfill the global:

```typescript
import fetch from "my-fetch";

globalThis.fetch = fetch;
```

Or pass it to the client:

```typescript
import Anthropic from "@anthropic-ai/sdk";
import fetch from "my-fetch";

const client = new Anthropic({ fetch });
```
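
The function that you pass can also wrap the built-in `fetch`. This minimal sketch logs the status of each request and how long it took. The `withTiming` helper and its log format are hypothetical:

```typescript
// Hypothetical helper: wraps a fetch function and logs one line per request.
function withTiming(baseFetch: typeof fetch, log: (line: string) => void): typeof fetch {
  return async (input, init) => {
    const start = Date.now();
    const response = await baseFetch(input, init);
    // `fetch` resolves when the headers arrive, so this excludes reading the body.
    log(`${init?.method ?? "GET"} ${response.status} ${Date.now() - start}ms`);
    return response;
  };
}
```

You would pass it as `new Anthropic({ fetch: withTiming(fetch, console.log) })`.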

### Fetch options

To set custom `fetch` options without overriding the `fetch` function, provide a `fetchOptions` object when you create the client or make a request. Request-specific options override client options.

```typescript
import Anthropic from "@anthropic-ai/sdk";

const client = new Anthropic({
  fetchOptions: {
    // `RequestInit` options
  }
});
```

### Configuring proxies

To modify proxy behavior, you can provide custom `fetchOptions` that add runtime-specific proxy options to requests:

<Tabs>
  <Tab title="Node.js">
    Install `undici` 7, which provides `ProxyAgent`:

    ```bash
    npm install undici@7
    ```

    ```typescript
    import Anthropic from "@anthropic-ai/sdk";
    import * as undici from "undici";

    const proxyAgent = new undici.ProxyAgent("http://localhost:8888");
    const client = new Anthropic({
      fetchOptions: {
        dispatcher: proxyAgent
      }
    });
    ```

    On Node.js 22 and 24, `ProxyAgent` from `undici` 8 doesn’t work with the built-in `fetch`, which the SDK uses.
  </Tab>

  <Tab title="Bun">
    ```typescript
    import Anthropic from "@anthropic-ai/sdk";

    const client = new Anthropic({
      fetchOptions: {
        proxy: "http://localhost:8888"
      }
    });
    ```
  </Tab>

  <Tab title="Deno">
    ```typescript
    import Anthropic from "npm:@anthropic-ai/sdk";

    const httpClient = Deno.createHttpClient({ proxy: { url: "http://localhost:8888" } });
    const client = new Anthropic({
      fetchOptions: {
        client: httpClient
      }
    });
    ```
  </Tab>
</Tabs>

## Beta features

Beta features are available before general release to get early feedback and test new functionality. You can check the availability of all of Claude’s capabilities and tools in the [Features overview](https://platform.claude.com/docs/en/build-with-claude/overview).

You can access most beta API features through the `beta` property of the client. To enable a beta feature, add the appropriate [beta header](https://platform.claude.com/docs/en/api/beta-headers) to the `betas` field when you create a message.

For example, to enable [context editing](https://platform.claude.com/docs/en/build-with-claude/context-editing):

```typescript
import Anthropic from "@anthropic-ai/sdk";

const client = new Anthropic();
const response = await client.beta.messages.create({
  model: "claude-opus-5-6",
  max_tokens: 1024,
  messages: [{ role: "user", content: "Hello, Claude" }],
  betas: ["context-management-2025-06-27"]
});
```

## Browser usage

Call the Claude API from your own back end, not from code that runs in a browser, even for an internal tool. Anyone who can open your webpage can copy a credential from its code, then use it for anything that credential allows (see [API key best practices](https://support.claude.com/en/articles/9767949-api-key-best-practices-keeping-your-keys-safe-and-secure)).

To develop or debug in a browser on your own computer, use a Developer API key [scoped to one workspace](https://platform.claude.com/docs/en/manage-claude/api-keys#scope) that holds no production data, and set a short [key expiration](https://platform.claude.com/docs/en/manage-claude/api-keys#key-expiration) when you create the key.

To enable browser support, set the `dangerouslyAllowBrowser` client option to `true`. Some organization and workspace settings, such as zero data retention (ZDR), still block browser requests with a 401 error. See [Browser-based applications](https://platform.claude.com/docs/en/manage-claude/authentication#browser-based-applications) on the Authentication page.
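
To reduce the chance of enabling the option outside local development, you could guard it with a hostname check. This is a minimal sketch in which the `localBrowserOptions` helper and its list of hostnames are assumptions:

```typescript
// Assumption: the hostnames that count as local development.
const LOCAL_HOSTNAMES = ["localhost", "127.0.0.1"];

// Hypothetical helper: returns client options only when the page is served locally.
function localBrowserOptions(hostname: string, apiKey: string) {
  if (!LOCAL_HOSTNAMES.includes(hostname)) {
    throw new Error(`Refusing to enable browser access on ${hostname}`);
  }
  return { apiKey, dangerouslyAllowBrowser: true };
}
```

You would call it as `new Anthropic(localBrowserOptions(window.location.hostname, apiKey))`. The check doesn’t hide a key that is written into the page’s code, so supply the key at runtime.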

## Platform integrations

<Note>
  For detailed platform setup guides with code examples, see:

  * [Amazon Bedrock (`bedrock-mantle`)](https://platform.claude.com/docs/en/build-with-claude/claude-in-amazon-bedrock)
  * [Amazon Bedrock (`bedrock-runtime`)](https://platform.claude.com/docs/en/build-with-claude/claude-on-amazon-bedrock-legacy)
  * [Claude Platform on AWS](https://platform.claude.com/docs/en/build-with-claude/claude-platform-on-aws)
  * [Claude Models on Google Cloud (Google managed)](https://platform.claude.com/docs/en/build-with-claude/claude-models-on-google-cloud/google-managed)
  * [Microsoft Foundry](https://platform.claude.com/docs/en/build-with-claude/claude-in-microsoft-foundry)

  See also [Claude Models on Google Cloud (Anthropic managed)](https://platform.claude.com/docs/en/build-with-claude/claude-models-on-google-cloud/anthropic-managed).
</Note>

The TypeScript SDK supports the following platforms:

* **Claude Models on Google Cloud (Google managed):** `npm install @anthropic-ai/vertex-sdk` provides the `AnthropicVertex` client.
* **Bedrock:** `npm install @anthropic-ai/bedrock-sdk` provides the `AnthropicBedrockMantle` client, and `AnthropicBedrock` for the `bedrock-runtime` path.
* **Claude Platform on AWS:** `npm install @anthropic-ai/aws-sdk` provides the `AnthropicAws` client. Pass `workspaceId` to the constructor or set the `ANTHROPIC_AWS_WORKSPACE_ID` environment variable. Available in beta.
* **Foundry:** `npm install @anthropic-ai/foundry-sdk` provides the `AnthropicFoundry` client.

Use `AnthropicBedrockMantle` with the `bedrock-mantle` endpoint, and `AnthropicBedrock` with the `InvokeModel` API on the `bedrock-runtime` endpoint.

The TypeScript SDK also supports Claude Models on Google Cloud (Anthropic managed) through the `AnthropicGoogleCloud` client. This client is in beta. To install it, run `npm install @anthropic-ai/google-cloud-sdk`. Pass `workspaceId` to the constructor or set the `ANTHROPIC_GOOGLE_CLOUD_WORKSPACE_ID` environment variable. See [Project, location, and workspace resolution](https://platform.claude.com/docs/en/build-with-claude/claude-models-on-google-cloud/anthropic-managed#project-location-and-workspace-resolution) for how the client resolves the workspace ID.

## Semantic versioning

This package generally follows [SemVer](https://semver.org/spec/v2.0.0.html) conventions, though certain backward-incompatible changes may be released as minor versions:

1. Changes that only affect static types, without breaking runtime behavior.
2. Changes to library internals that are technically public but not intended or documented for external use.
3. Changes that aren’t expected to impact the vast majority of users in practice.

Backward compatibility is a priority so that you can rely on smooth upgrades.

Every request to the Claude API uses an API version. With this SDK, your requests use the API version that was current when your SDK’s major version was released, so you move to a new API version by upgrading to a new major version. Version 1.0.0 is the first to use `2026-10-21`. See [Migrating to API version 2026-10-21](https://platform.claude.com/docs/en/api/migration-2026-10-21#upgrade) for how to upgrade.

## Frequently asked questions

See the [GitHub repository](https://github.com/anthropics/anthropic-sdk-typescript) for FAQs, issues, and community support.

## Additional resources

* [GitHub repository](https://github.com/anthropics/anthropic-sdk-typescript)
* [TypeScript API Reference](https://platform.claude.com/docs/en/api/typescript)
* [Streaming Messages](https://platform.claude.com/docs/en/build-with-claude/streaming)
* [Tool use with Claude](https://platform.claude.com/docs/en/agents-and-tools/tool-use/overview)
