---
title: Authenticate the Terraform provider
url: https://platform.claude.com/docs/en/cli-sdks-libraries/sdks/terraform/authentication
description: Give the Terraform provider a credential in a pipeline or at a terminal, and use more than one identity.
---

Before you set up a credential, check [Credentials for each resource](https://platform.claude.com/docs/en/cli-sdks-libraries/sdks/terraform/behavior#credentials-for-each-resource) for the scope that your resources need. Use [Workload Identity Federation](https://platform.claude.com/docs/en/manage-claude/workload-identity-federation) for pipelines and other automation. Use an `ant auth login` profile when you run Terraform yourself at a terminal. The provider blocks and credentials on this page are for the Claude API, except those in the [Cloud platforms](https://platform.claude.com/docs/en/cli-sdks-libraries/sdks/terraform/authentication#cloud-platforms) section.

## Run Terraform from a pipeline

1. [Set up federation](https://platform.claude.com/docs/en/manage-claude/workload-identity-federation#set-up-federation) to create a service account, an issuer, and a rule. To create all three with Terraform instead, first sign in with `ant auth login --profile admin --scope org:admin`. Then apply [Example: a team’s workspace and CI identity](https://platform.claude.com/docs/en/cli-sdks-libraries/sdks/terraform/authentication#example-a-teams-workspace-and-ci-identity) once at a terminal.
2. In the job, save the workload’s identity token to a file. The guide for your [identity provider](https://platform.claude.com/docs/en/manage-claude/workload-identity-federation#identity-providers) shows where the token comes from.
3. Write a [federation profile](https://platform.claude.com/docs/en/manage-claude/wif-reference#federation-profile-example) that names your rule, service account, organization, and token file. If the rule covers all workspaces or more than one, the profile file’s `workspace_id` setting names the workspace to use. Save it as `configs/<name>.json` in the [configuration directory](https://platform.claude.com/docs/en/manage-claude/wif-reference#configuration-directory).
4. Set `ANTHROPIC_PROFILE` to `<name>`.

If your job or shell exports `ANTHROPIC_API_KEY` or `ANTHROPIC_AUTH_TOKEN`, remove that variable. Unless the provider block sets `profile`, either variable takes precedence over a profile when it’s set, and the provider prints no warning.

Use a profile rather than the [federation environment variables](https://platform.claude.com/docs/en/manage-claude/wif-reference#environment-variables). Otherwise, `terraform apply` fails on GitHub Actions. The command connects twice, once to plan and once to apply. By default, the API accepts a GitHub Actions identity token only once (see [JWT verification](https://platform.claude.com/docs/en/manage-claude/wif-reference#jwt-verification)), so the second connection needs the access token that a profile saves.
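
With this setup, the configuration itself holds no credential. This minimal sketch shows what the pipeline’s provider block could look like. It assumes that the provider’s source address is `anthropics/anthropic`, as its Terraform Registry URL suggests. The variable name `organization_id` and the profile name `ci` are placeholders.

```hcl
terraform {
  required_providers {
    anthropic = {
      # Assumption: source address inferred from the Terraform Registry URL.
      source = "anthropics/anthropic"
    }
  }
}

variable "organization_id" {
  type        = string
  description = "ID of the organization that the pipeline deploys to."
}

# No key, token, or profile here. The provider finds the federation profile
# through ANTHROPIC_PROFILE, which the job sets (for example, to the
# hypothetical name "ci" for configs/ci.json).
provider "anthropic" {
  organization_id = var.organization_id
}
```

Because the profile name comes from the environment, the same configuration also runs at a terminal with the active `ant auth login` profile.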

## Run Terraform at a terminal

Run [`ant auth login`](https://platform.claude.com/docs/en/cli-sdks-libraries/cli/authentication#interactive-login). Each login makes its profile the active one, so the provider finds it without any variable set. A variable earlier in the [lookup order](https://platform.claude.com/docs/en/cli-sdks-libraries/sdks/terraform/behavior#credential-lookup-order), such as `ANTHROPIC_API_KEY`, takes precedence over a login, so unset it.

If you can use neither federation nor a login, see [Authentication](https://platform.claude.com/docs/en/manage-claude/authentication) for other ways to authenticate.

## Pin the provider to one credential

For the order in which the provider looks for a credential, see [Credential lookup order](https://platform.claude.com/docs/en/cli-sdks-libraries/sdks/terraform/behavior#credential-lookup-order).

To make a configuration always use one profile, set `profile` in the provider block. The block then ignores every other credential in the environment.
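
For example, this sketch pins the default provider block to one profile. The profile name `ci` is a placeholder for a profile that you already created, and the sketch assumes that your configuration declares `var.organization_id`.

```hcl
provider "anthropic" {
  # Assumes that this variable is declared elsewhere in the configuration.
  organization_id = var.organization_id

  # Hypothetical profile name. With `profile` set, this block ignores other
  # credentials in the environment, such as ANTHROPIC_API_KEY.
  profile = "ci"
}
```

The block holds only the profile’s name, not the credential that the profile refers to.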

Don’t write a key or token in the provider block, because anything you write there also ends up in plan files.

## Organization credentials

On the Claude API, a [Workload Identity Federation profile](https://platform.claude.com/docs/en/manage-claude/wif-reference#profile-configuration-file) can manage the [organization resources](https://platform.claude.com/docs/en/cli-sdks-libraries/sdks/terraform/behavior#organization-resources), within the limits in [Permissions and constraints](https://platform.claude.com/docs/en/manage-claude/wif-admin-api#permissions-and-constraints). The profile’s federation rule must grant the `org:admin` scope and target a service account whose `organization_role` is `admin`. The default role, `developer`, isn’t enough. Create the `org:admin` rule in the Claude Console, as [Bootstrap a workload to manage WIF](https://platform.claude.com/docs/en/manage-claude/wif-admin-api#bootstrap-a-workload-to-manage-wif) describes.

At a terminal, an organization admin can sign in with `ant auth login --profile admin --scope org:admin` (see [Admin access](https://platform.claude.com/docs/en/cli-sdks-libraries/cli/authentication#admin-access)). That makes `admin` the active profile. To switch back, run `ant profile activate default`.
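
This sketch shows a service account that an `org:admin` rule could target. The names `org_admin` and `terraform-org-admin` are placeholders. It assumes that you apply it at a terminal with the `admin` profile, and that your credential is allowed to create an account with the `admin` role. Check [Permissions and constraints](https://platform.claude.com/docs/en/manage-claude/wif-admin-api#permissions-and-constraints) before you rely on it.

```hcl
# Hypothetical names. Assumption: the active credential may create an
# account whose organization role is admin.
resource "anthropic_service_account" "org_admin" {
  name              = "terraform-org-admin"
  description       = "Manages organization resources from Terraform."
  organization_role = "admin" # The default, "developer", isn't enough.
}

# Use this ID to find the account when you create the rule in the Console.
output "org_admin_service_account_id" {
  value = anthropic_service_account.org_admin.id
}
```

The `org:admin` rule itself isn’t in the configuration, because you create it in the Claude Console.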

Don’t keep a long-lived organization admin credential on a shared runner. Provisioners, external data sources, and other providers in the same configuration can read credentials from the environment.

### Example: a team’s workspace and CI identity

This example is based on [`organization/federated-ci`](https://github.com/anthropics/terraform-provider-anthropic/tree/main/examples/organization/federated-ci) in the provider’s repository. It sets up a team: a workspace, a service account with the developer role there, a federation issuer, and a federation rule. The issuer and rule let the team’s GitHub Actions workflows act as the service account, with no stored credential.

Declare and set the variables `github_repository_id` and `github_repository_owner_id` as strings that hold the numeric IDs of the team’s GitHub repository and its owner. To find both IDs, run `gh api repos/example-org/research-agents --jq '.id, .owner.id'`, replacing `example-org/research-agents` with your repository’s full name. The command prints the repository’s ID, then its owner’s.
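
One way to declare the two variables is this sketch. The `validation` blocks are an optional addition, not a provider requirement. They catch a name entered in place of an ID.

```hcl
variable "github_repository_id" {
  type        = string
  description = "Numeric ID of the team's GitHub repository."

  # Optional: reject anything that isn't all digits, such as a repository name.
  validation {
    condition     = can(regex("^[0-9]+$", var.github_repository_id))
    error_message = "Use the repository's numeric ID, not its name."
  }
}

variable "github_repository_owner_id" {
  type        = string
  description = "Numeric ID of the user or organization that owns the repository."

  # Optional: reject anything that isn't all digits, such as an owner's login.
  validation {
    condition     = can(regex("^[0-9]+$", var.github_repository_owner_id))
    error_message = "Use the owner's numeric ID, not its name."
  }
}
```

Set the values in a `.tfvars` file, or in the `TF_VAR_github_repository_id` and `TF_VAR_github_repository_owner_id` environment variables.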

The example’s resource blocks use the default provider block, so sign in with `ant auth login --profile admin --scope org:admin` before you apply. You need the aliased block from [Manage organization and workspace resources together](https://platform.claude.com/docs/en/cli-sdks-libraries/sdks/terraform/authentication#manage-organization-and-workspace-resources-together) only if your configuration also manages [Managed Agents resources](https://platform.claude.com/docs/en/cli-sdks-libraries/sdks/terraform/behavior#managed-agents-resources) in a workspace that already exists. For a workspace that Terraform creates, see [Use a workspace that Terraform creates](https://platform.claude.com/docs/en/cli-sdks-libraries/sdks/terraform/authentication#use-a-workspace-that-terraform-creates).

If your organization already has an issuer for GitHub Actions, don’t create another. Bring the existing issuer under Terraform as [Import existing resources](https://platform.claude.com/docs/en/cli-sdks-libraries/sdks/terraform/operations#import-existing-resources) describes, and set `name` to its current name. If that issuer backs a rule with the `org:admin` scope, make any later change to the issuer in the Claude Console.
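
This sketch uses a Terraform `import` block to adopt an existing issuer as the example’s `anthropic_federation_issuer.github` resource. The variable `github_issuer_id` is a placeholder for the issuer’s import ID. The resource’s reference page on the Terraform Registry shows its import ID. The provider requires Terraform 1.11 or later, which accepts a variable in `id`.

```hcl
# Hypothetical variable.
variable "github_issuer_id" {
  type        = string
  description = "Import ID of the organization's existing GitHub Actions issuer."
}

# The resource's reference page on the Terraform Registry shows its import ID.
import {
  to = anthropic_federation_issuer.github
  id = var.github_issuer_id
}
```

Run `terraform plan` first, and check that the plan imports the issuer instead of creating or changing it.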

Add these resource blocks to the configuration from [Add the provider block](https://platform.claude.com/docs/en/cli-sdks-libraries/sdks/terraform#add-the-provider-block):

```hcl
resource "anthropic_workspace" "research" {
  name = "research"
}

resource "anthropic_service_account" "ci" {
  name        = "research-ci"
  description = "Deploys the research team's agents from CI."

  # A rename replaces the account, and the API won't archive the old one while
  # the federation rule later in this example still targets it.
  lifecycle {
    create_before_destroy = true
  }
}

resource "anthropic_workspace_service_account" "ci" {
  workspace_id       = anthropic_workspace.research.id
  service_account_id = anthropic_service_account.ci.id
  workspace_role     = "workspace_developer"
}

# GitHub's OIDC issuer. Its signing keys come from OIDC discovery.
resource "anthropic_federation_issuer" "github" {
  name       = "github-actions"
  issuer_url = "https://token.actions.githubusercontent.com"
}

# This rule applies when a push to the repository's main branch starts a
# workflow run. The run exchanges its OIDC token for a short-lived access
# token that acts as the service account in the workspace. The rule matches
# claims, not the token's subject, because GitHub Actions writes the subject
# in more than one format.
resource "anthropic_federation_rule" "deploy" {
  name      = "research-deploy"
  issuer_id = anthropic_federation_issuer.github.id
  match = {
    claims = {
      repository_id       = var.github_repository_id
      repository_owner_id = var.github_repository_owner_id
      ref                 = "refs/heads/main"
      event_name          = "push"
    }
  }
  oauth_scope = "workspace:developer"
  target = {
    service_account = { service_account_id = anthropic_service_account.ci.id }
  }
  workspace_id = anthropic_workspace.research.id
}

# The workflow authenticates with this rule.
output "federation_rule_id" {
  value = anthropic_federation_rule.deploy.id
}
```

A service account is only an identity. What it can do comes from its workspace memberships and from the federation rules that target it. A token gets only what both the rule’s `oauth_scope` and the service account’s `organization_role` allow. `organization_role` is an optional argument that sets the account’s role in the organization. The example doesn’t set it, so the account gets the default, `developer`. For details, see [Permission boundaries](https://platform.claude.com/docs/en/manage-claude/wif-reference#permission-boundaries).

To run Terraform from the team’s workflow, follow the steps in [Run Terraform from a pipeline](https://platform.claude.com/docs/en/cli-sdks-libraries/sdks/terraform/authentication#run-terraform-from-a-pipeline). The rule’s scope is `workspace:developer`, so that workflow can manage resources inside the workspace, but not organization resources such as those in this example.

### Manage organization and workspace resources together

Give each provider block only the access it needs. [Credentials for each resource](https://platform.claude.com/docs/en/cli-sdks-libraries/sdks/terraform/behavior#credentials-for-each-resource) shows which credential each resource accepts. To manage organization resources and [Managed Agents resources](https://platform.claude.com/docs/en/cli-sdks-libraries/sdks/terraform/behavior#managed-agents-resources) in one configuration, use two provider blocks:

* The default provider block from [Add the provider block](https://platform.claude.com/docs/en/cli-sdks-libraries/sdks/terraform#add-the-provider-block) has no alias. Every resource without a `provider` line uses this block. At a terminal, this block uses the active profile, so make that a workspace login. Run `ant profile activate default`. If you have no profile named `default`, run `ant auth login --profile default` instead.
* A second block has an alias, and its `profile` argument names the organization-level profile. This block can’t set `workspace_id`. Each organization resource or data source names this block in its `provider` line.

This example shows the second block, and a resource that uses it:

```hcl
# The profile from `ant auth login --profile admin --scope org:admin`.
provider "anthropic" {
  alias           = "admin"
  organization_id = var.organization_id
  profile         = "admin"
}

resource "anthropic_workspace" "research" {
  provider = anthropic.admin
  name     = "research"
}
```

The default block’s Managed Agents resources go in the workspace its credential acts in, which must exist before you plan. For a workspace that Terraform creates, see [Use a workspace that Terraform creates](https://platform.claude.com/docs/en/cli-sdks-libraries/sdks/terraform/authentication#use-a-workspace-that-terraform-creates).

## Use a workspace that Terraform creates

To manage [Managed Agents resources](https://platform.claude.com/docs/en/cli-sdks-libraries/sdks/terraform/behavior#managed-agents-resources) in a workspace that Terraform creates, use two configurations. One `terraform apply` can’t both create the workspace and manage those resources, because the provider authenticates before it plans, and the credential determines the workspace. The first configuration creates the workspace and a federation rule for it, as [Example: a team’s workspace and CI identity](https://platform.claude.com/docs/en/cli-sdks-libraries/sdks/terraform/authentication#example-a-teams-workspace-and-ci-identity) does. The second runs with a credential for that workspace.

Set `workspace_id` in the second configuration’s provider block, so that the provider stops if the credential acts in another workspace. For a personal or service account key scoped to the organization, `workspace_id`, not the credential, determines the workspace.
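
This sketch shows one way to pass the workspace from the first configuration to the second. The directory names and the names `research_workspace_id` and `workspace_id` for the output and variable are placeholders. It assumes that the first configuration holds the example’s `anthropic_workspace.research` resource, and that the second declares `var.organization_id`.

```hcl
# organization/outputs.tf (hypothetical path, first configuration)

# Expose the new workspace's ID so that the second configuration can use it.
output "research_workspace_id" {
  value = anthropic_workspace.research.id
}
```

```hcl
# agents/providers.tf (hypothetical path, second configuration)

variable "workspace_id" {
  type        = string
  description = "ID of the workspace that the first configuration created."
}

provider "anthropic" {
  # Assumes that this variable is declared elsewhere in the configuration.
  organization_id = var.organization_id

  # The provider stops if the credential acts in any other workspace.
  workspace_id = var.workspace_id
}
```

After you apply the first configuration, run `terraform output -raw research_workspace_id` in its directory, and use the value for the second configuration’s `workspace_id` variable.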

## Multiple identities

To work as more than one identity in a single configuration, give each extra identity its own aliased provider block. A resource then selects a block with `provider`, and a module with `providers`:

```hcl
# Identity 1: whatever the environment provides, such as a federation
# profile in ANTHROPIC_PROFILE or the active `ant auth login` profile.
provider "anthropic" {
  organization_id = var.organization_id
}

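variable "research_organization_id" {
  type        = string
  description = "ID of the organization that the research profile belongs to."
}

# Identity 2: the `ant auth login --profile research` profile and
# nothing else, in a different organization.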
provider "anthropic" {
  alias           = "research"
  organization_id = var.research_organization_id
  profile         = "research"
}

module "research" {
  source    = "./modules/research"
  providers = { anthropic = anthropic.research }
}
```
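
The module that receives the block declares the provider but doesn’t configure it. This is a minimal sketch of that side. The file name is a placeholder, and `anthropics/anthropic` is the only official source address for the provider.

```hcl
# modules/research/versions.tf (hypothetical file name)

terraform {
  required_providers {
    anthropic = {
      source = "anthropics/anthropic"
    }
  }
}

# No provider block here. Resources in this module use the block that the
# caller passes in `providers`, which is anthropic.research in this example.
```

Without `required_providers`, Terraform assumes that a provider named `anthropic` comes from the `hashicorp` namespace, so it wouldn’t match the provider that the caller passes.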

The [`managed-agents/multiple-identities`](https://github.com/anthropics/terraform-provider-anthropic/tree/main/examples/managed-agents/multiple-identities) example in the provider’s repository shows the full pattern, including a module used twice.

`ant auth login --profile research` makes `research` the active profile, so the first block also uses it, unless an environment variable comes earlier in the [lookup order](https://platform.claude.com/docs/en/cli-sdks-libraries/sdks/terraform/behavior#credential-lookup-order). That profile belongs to a different organization than the first block’s `organization_id`, so the provider stops with an error before any plan or apply. To switch back, run `ant profile activate default`.

## Pin a federation rule to its workload

* Match on `claims` that identify the workload, such as the repository, its owner, the branch or environment, and the event that started the run. Prefer claims that hold IDs over names, because someone can reuse a name after a rename or a deletion.
* Some issuers serve many customers, such as the issuer of a hosted CI service. There, every rule must name your own organization, project, or repository on that platform. Otherwise, the rule would accept tokens from every customer of that issuer.
* On certain shared issuers, such as GitHub Actions and GitLab.com, the API rejects a rule that would accept tokens from every customer. Don’t rely on that check for other issuers. On GitHub Actions, use the `repository_id` claim to identify your repository.
* Use a `subject_prefix` if your issuer always writes the subject in the same format. The prefix should name your organization or project, and the branch or environment. Without a trailing `*`, a `subject_prefix` must equal the whole subject.
* Set `audience` only if your workloads mint tokens with a custom audience.
* Prefer `workspace_id` over `applies_to_all_workspaces`, unless the rule must apply to every workspace in the organization.
* Let an issuer find its signing keys through OIDC discovery. Avoid setting inline keys in the issuer’s `jwks` attribute. Inline keys rotate only when you change the configuration.

For how each match field works, see [Rule matching semantics](https://platform.claude.com/docs/en/manage-claude/wif-reference#rule-matching-semantics).
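
This sketch applies the `subject_prefix` advice to a Kubernetes cluster, which writes a service account token’s subject as `system:serviceaccount:<namespace>:<name>`. The issuer URL, namespace, and resource names are placeholders. `subject_prefix` and `audience` sit in `match`. In this sketch, the cluster’s issuer supports OIDC discovery, and the service account and workspace come from the earlier team example.

```hcl
# Hypothetical issuer. No `jwks`, so the keys come from OIDC discovery.
resource "anthropic_federation_issuer" "cluster" {
  name       = "research-cluster"
  issuer_url = "https://oidc.example.com/research-cluster"
}

resource "anthropic_federation_rule" "cluster_deploy" {
  name      = "research-cluster-deploy"
  issuer_id = anthropic_federation_issuer.cluster.id

  match = {
    # No trailing *, so the value must equal the whole subject. Only the
    # hypothetical "deployer" account in "research-prod" matches.
    subject_prefix = "system:serviceaccount:research-prod:deployer"

    # Set the same value on the pod's serviceAccountToken projection, so that
    # Anthropic rejects the cluster's default-audience tokens.
    audience = "https://api.anthropic.com"
  }

  oauth_scope = "workspace:developer"
  target = {
    service_account = { service_account_id = anthropic_service_account.ci.id }
  }

  # One workspace, rather than applies_to_all_workspaces.
  workspace_id = anthropic_workspace.research.id
}
```

A value such as `system:serviceaccount:research-prod:*` would match every service account in the namespace, so use the exact subject when only one workload needs access.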

Through the API, a rule’s `oauth_scope` can only be `workspace:developer` or `workspace:inference`. Manage rules with any other scope, such as `org:admin`, in the Claude Console. See [Permissions and constraints](https://platform.claude.com/docs/en/manage-claude/wif-admin-api#permissions-and-constraints).

Set a rule’s `issuer_id` and `target.service_account.service_account_id` by reference, as in `issuer_id = anthropic_federation_issuer.github.id`, not as literal strings. The references tell Terraform to destroy the rule before the issuer or the service account. The order matters because the API can’t archive an issuer or a service account while an unarchived rule refers to it.

## Cloud platforms

To manage resources on a cloud platform, set `platform` in the provider block. The [Terraform Registry](https://registry.terraform.io/providers/anthropics/anthropic/latest/docs) lists every argument. For each platform’s resources, see [Resources on each cloud platform](https://platform.claude.com/docs/en/cli-sdks-libraries/sdks/terraform/behavior#resources-on-each-cloud-platform).

### Claude Platform on AWS

Create your first workspace in the AWS Console. To find its ID, see [Obtain your workspace ID](https://platform.claude.com/docs/en/build-with-claude/claude-platform-on-aws#obtain-your-workspace-id). Set `aws_region` to the [workspace’s AWS region](https://platform.claude.com/docs/en/build-with-claude/claude-platform-on-aws#workspace-scoping).

All of these arguments are required:

```hcl
provider "anthropic" {
  platform       = "aws"
  aws_region     = "us-west-2"
  aws_account_id = "123456789012"
  workspace_id   = "wrkspc_01AbCdEf23GhIj"
}
```

The provider signs requests with AWS credentials from the [default AWS credential provider chain](https://platform.claude.com/docs/en/build-with-claude/claude-platform-on-aws#sig-v4-authentication), or from the profile in `aws_profile`. The provider stops unless the credentials belong to the account in `aws_account_id`. They also need the permissions in [IAM policies](https://platform.claude.com/docs/en/build-with-claude/claude-platform-on-aws#iam-policies).

`anthropic_workspace` creates a workspace in the block’s `aws_region`. To use that workspace, apply the resource in one configuration. Then put the workspace’s ID in the provider block of a second configuration.
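
This sketch shows the first of those two configurations. The AWS profile name `terraform`, the workspace name `staging`, and the output name are placeholders. The provider block still needs the ID of a workspace that already exists, such as the one that you created in the AWS Console.

```hcl
provider "anthropic" {
  platform       = "aws"
  aws_region     = "us-west-2"
  aws_account_id = "123456789012"
  workspace_id   = "wrkspc_01AbCdEf23GhIj" # An existing workspace.
  aws_profile    = "terraform"             # Optional; hypothetical profile name.
}

# Created in us-west-2, the provider block's aws_region.
resource "anthropic_workspace" "staging" {
  name = "staging" # Hypothetical name.
}

# Put this value in the second configuration's `workspace_id`.
output "staging_workspace_id" {
  value = anthropic_workspace.staging.id
}
```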

### Claude Models on Google Cloud (Anthropic managed)

Use the Default Workspace, or [create another workspace](https://platform.claude.com/docs/en/build-with-claude/claude-models-on-google-cloud/anthropic-managed#workspaces) in the Claude Console or with `anthropic_workspace` in a separate configuration. To find a workspace’s ID, see [Find your workspace ID](https://platform.claude.com/docs/en/build-with-claude/claude-models-on-google-cloud/anthropic-managed#find-your-workspace-id).

All of these arguments are required:

```hcl
provider "anthropic" {
  platform             = "google_cloud"
  google_cloud_project = "my-project-id"
  workspace_id         = "wrkspc_01AbCdEf23GhIj"
}
```

The provider authenticates with [Application Default Credentials](https://platform.claude.com/docs/en/build-with-claude/claude-models-on-google-cloud/anthropic-managed#authentication). The account behind them needs an [IAM role](https://platform.claude.com/docs/en/build-with-claude/claude-models-on-google-cloud/anthropic-managed#iam-roles) on the project. Resources that act on your whole organization, such as `anthropic_external_key` and `anthropic_workspace`, need `roles/claude.admin`.
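
As a sketch, a separate configuration that creates a workspace could look like this. The workspace name `staging` and the output name are placeholders. It assumes that the account behind Application Default Credentials has `roles/claude.admin`.

```hcl
provider "anthropic" {
  platform             = "google_cloud"
  google_cloud_project = "my-project-id"
  workspace_id         = "wrkspc_01AbCdEf23GhIj" # An existing workspace.
}

# Acts on the whole organization, so it needs roles/claude.admin.
resource "anthropic_workspace" "staging" {
  name = "staging" # Hypothetical name.
}

# Put this value in `workspace_id` in the configuration that uses the workspace.
output "staging_workspace_id" {
  value = anthropic_workspace.staging.id
}
```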

### Claude Managed Agents on Amazon Bedrock

To set up your AWS account, see [Claude Managed Agents for Amazon Bedrock](https://platform.claude.com/docs/en/managed-agents/amazon-bedrock#set-up-your-aws-account). Set `aws_region` to one of the [AWS regions where Claude Managed Agents is available](https://platform.claude.com/docs/en/build-with-claude/claude-in-amazon-bedrock#claude-managed-agents-regions).

All of these arguments are required except `workspace_id`:

```hcl
provider "anthropic" {
  platform       = "bedrock"
  aws_region     = "us-east-1"
  aws_account_id = "123456789012"
  workspace_id   = "proj_01AbCdEf23GhIj"
}
```

`workspace_id` names the Amazon Bedrock project: `default`, or an ID that starts with `proj_`. It defaults to `default`, and the provider doesn’t check that the project exists. The provider doesn’t create IAM roles or Amazon Bedrock projects.

The provider signs requests with AWS credentials from the default AWS credential provider chain, or from the profile in `aws_profile`. The provider stops unless the credentials belong to the account in `aws_account_id`. Unset `AWS_BEARER_TOKEN_BEDROCK`. Claude Managed Agents doesn’t accept an Amazon Bedrock API key, so the provider stops if that variable is set.
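
For example, this sketch uses a named AWS profile and the `default` project. The profile name `terraform` is a placeholder for a profile in your AWS configuration.

```hcl
provider "anthropic" {
  platform       = "bedrock"
  aws_region     = "us-east-1"
  aws_account_id = "123456789012"

  # Hypothetical profile name. Its credentials must belong to aws_account_id.
  aws_profile = "terraform"

  # No workspace_id, so the provider uses the project named "default".
}
```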

If your AWS account doesn’t have Claude Managed Agents in `aws_region`, or the project doesn’t exist, a run that reads or deletes a resource stops with `Cannot tell whether the resource exists`. Either way, the resource stays in state. Check `aws_region` and `workspace_id`, and run the command again. Run `terraform state rm` only if the resource is gone.

These arguments aren’t available on this platform:

* `organization_id`
* `profile`
* `api_key`
* `auth_token`
* `base_url`