---
title: How the Terraform provider behaves
url: https://platform.claude.com/docs/en/cli-sdks-libraries/sdks/terraform/behavior
description: "Facts to look up about the Anthropic Terraform provider: where it finds credentials, what destroy does, and what state holds."
---

## Credential lookup order

The provider uses the first credential it finds, in this order:

1. `profile`, `api_key`, or `auth_token` in the provider block.
2. The `ANTHROPIC_API_KEY` environment variable.
3. The `ANTHROPIC_AUTH_TOKEN` environment variable.
4. The profile named by `ANTHROPIC_PROFILE`.
5. The [federation environment variables](https://platform.claude.com/docs/en/manage-claude/wif-reference#environment-variables).
6. The active profile.
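
Because the provider block comes first in this order, naming a profile there keeps a key left in your shell from being picked up instead. A minimal sketch, in which the profile name `ci-deploy` is hypothetical and the organization ID is a placeholder:

```hcl
provider "anthropic" {
  organization_id = "00000000-0000-0000-0000-000000000000" # Placeholder ID

  # Hypothetical profile name. A profile set here is found first, so the
  # provider doesn't fall back to ANTHROPIC_API_KEY or ANTHROPIC_AUTH_TOKEN.
  profile = "ci-deploy"
}
```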

## Organization pin

On the Claude API, every provider block requires `organization_id`. The cloud platforms use other arguments, as [Cloud platforms](https://platform.claude.com/docs/en/cli-sdks-libraries/sdks/terraform/authentication#cloud-platforms) describes. Find the ID on the [Organization settings](https://platform.claude.com/settings/organization) page in the Claude Console, or in the output of `ant auth status`.

Before it plans or applies anything, the provider confirms that its credentials belong to that organization, and stops if they don’t:

```text wrap
the configured credentials belong to organization 11111111-..., but the
provider is pinned to organization_id = 00000000-...; refusing to plan or
apply. Use credentials for that organization or update organization_id
```

If you switch organizations, the provider can stop with `Resource belongs to another organization`. If the plan instead proposes to create a resource again, applying that plan leaves the original resource outside Terraform’s management.

The provider reads its `organization_id` and `workspace_id` arguments only from the provider block. The `ANTHROPIC_ORGANIZATION_ID` and `ANTHROPIC_WORKSPACE_ID` [federation environment variables](https://platform.claude.com/docs/en/manage-claude/wif-reference#environment-variables), and a profile file’s settings of the same names, belong to the credential. A profile’s `workspace_id`, for example, names the workspace to sign in to.

## Workspace pin

`workspace_id` is optional on the Claude API. When you set it, the provider checks the workspace as well as the organization:

```hcl
provider "anthropic" {
  organization_id = "00000000-0000-0000-0000-000000000000"
  workspace_id    = "wrkspc_00000000000000000000000"
}
```

Find the ID under [Workspaces in the Claude Console](https://platform.claude.com/settings/workspaces).

The credential determines which workspace the provider acts in, and `workspace_id` only checks it. If the credential acts in a different workspace, the provider stops with an error. The exception is a [personal or service account key](https://platform.claude.com/docs/en/manage-claude/api-keys#key-types) scoped to the organization, which acts in the workspace that `workspace_id` names. If the key can’t use that workspace, the provider stops with an error.

Which workspace a credential acts in depends on its type and its [OAuth scopes](https://platform.claude.com/docs/en/manage-claude/wif-reference#oauth-scopes):

| Credential | Workspace that it acts in |
| ----- | ----- |
| Federation profile, unless its only scope is `org:admin` | Its rule’s workspace. If the rule covers all workspaces or more than one, the workspace in the profile file’s own `workspace_id` setting, not the provider block’s. |
| Login, unless its only scope is `org:admin` | The workspace that you picked when you signed in. Otherwise, the organization’s default workspace. To use another workspace, see [Switch between workspaces](https://platform.claude.com/docs/en/cli-sdks-libraries/cli/authentication#switch-between-workspaces). |
| Workspace-scoped [Developer API key](https://platform.claude.com/docs/en/manage-claude/api-keys#key-types) | The workspace it’s scoped to. |
| Federation or login token whose only scope is `org:admin` | None. |
| Admin API key | None. |

The credentials in the last two rows are organization-level. A block that uses one can’t set `workspace_id`.
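
One way to use both kinds of credential in a configuration is to give each its own provider block. This sketch assumes two hypothetical profiles: `team-developer`, which acts in the pinned workspace, and `org-admin`, whose only scope is `org:admin`. The IDs are placeholders, and the workspace’s own arguments are left out.

```hcl
# Default block: a workspace-level credential, pinned to its workspace.
provider "anthropic" {
  organization_id = "00000000-0000-0000-0000-000000000000" # Placeholder ID
  workspace_id    = "wrkspc_00000000000000000000000"       # Placeholder ID
  profile         = "team-developer"                       # Hypothetical profile
}

# Aliased block: an organization-level credential, so no workspace_id.
provider "anthropic" {
  alias           = "admin"
  organization_id = "00000000-0000-0000-0000-000000000000" # Placeholder ID
  profile         = "org-admin"                            # Hypothetical profile
}

resource "anthropic_workspace" "team" {
  # Select the organization-level block for this resource.
  provider = anthropic.admin

  # Other arguments omitted. See the resource's Registry page.
}
```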

Some [personal keys and service account keys](https://platform.claude.com/docs/en/manage-claude/api-keys#key-types) are scoped to the organization, not to one workspace. The provider treats such a key as an organization-level credential unless the block sets `workspace_id`. With `workspace_id`, the key can also manage the [organization resources that accept it](https://platform.claude.com/docs/en/cli-sdks-libraries/sdks/terraform/behavior#credentials-for-each-resource).

A login with only `org:admin` isn’t tied to a workspace. A federation token with only that scope is tied to one, but you can’t pin it with `workspace_id`. For such a token to manage [organization webhooks](https://platform.claude.com/docs/en/manage-claude/organization-webhooks#before-you-begin), that workspace must be your organization’s [default workspace](https://platform.claude.com/docs/en/manage-claude/workspaces#how-workspaces-work). The table’s first row says how a federation token gets its workspace.

## Resources and what `terraform destroy` does

For each resource’s arguments and attributes, see its reference page on the [Terraform Registry](https://registry.terraform.io/providers/anthropics/anthropic/latest/docs). The provider has more resource types than these docs cover, and the Registry lists them all. Some resources have [deletion protection](https://platform.claude.com/docs/en/cli-sdks-libraries/sdks/terraform/behavior#deletion-protection), which is on by default. While it’s on, `terraform destroy` stops with an error instead of doing what the following tables say.

### Organization resources

The organization resources manage your organization’s [workspaces](https://platform.claude.com/docs/en/manage-claude/workspaces) and their members, its [service accounts and federation rules](https://platform.claude.com/docs/en/manage-claude/workload-identity-federation), its [encryption keys](https://platform.claude.com/docs/en/manage-claude/cmek), and its [OpenTelemetry destinations](https://platform.claude.com/docs/en/manage-claude/opentelemetry/api). They call the [Admin API](https://platform.claude.com/docs/en/manage-claude/admin-api). For the rest of the Admin API, such as Developer API keys, invites, and usage reports, call it directly. For a full example, see [Example: a team’s workspace and CI identity](https://platform.claude.com/docs/en/cli-sdks-libraries/sdks/terraform/authentication#example-a-teams-workspace-and-ci-identity).

| Resource | `terraform destroy` |
| ----- | ----- |
| `anthropic_workspace` | Archives the workspace and its Developer API keys permanently. |
| `anthropic_workspace_member` | Removes the user from the workspace. |
| `anthropic_service_account` | Archives the service account and its [service account keys](https://platform.claude.com/docs/en/manage-claude/api-keys#key-types) permanently. |
| `anthropic_workspace_service_account` | Removes the service account from the workspace. In the [default workspace](https://platform.claude.com/docs/en/manage-claude/workspaces#how-workspaces-work), destroy only sets the account’s role back to `workspace_user`. |
| `anthropic_federation_issuer` | Archives the issuer permanently. |
| `anthropic_federation_rule` | Archives the rule permanently. |
| `anthropic_federation_rule_workspace` | Disables the rule in that workspace. A rule with `applies_to_all_workspaces` set to `true` stays enabled there, as [Federation rules](https://platform.claude.com/docs/en/cli-sdks-libraries/sdks/terraform/behavior#federation-rules) describes. |
| `anthropic_external_key` | Deletes the key configuration, but only while no workspace, archived or not, uses the key. Attaching the key to a workspace is one-way. To stop managing the key, use a `removed` block with `lifecycle { destroy = false }`. |
| `anthropic_telemetry_destination` | Deletes the destination. |
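
To stop managing an external key without deleting it, you might replace its resource block with a `removed` block, which needs Terraform 1.7 or later. In this sketch, the resource name `main` is hypothetical:

```hcl
removed {
  # Hypothetical address of the resource block that you deleted.
  from = anthropic_external_key.main

  lifecycle {
    # Drop the key from state without calling the API to delete it.
    destroy = false
  }
}
```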

Use `anthropic_workspace_member` for people with an organization role such as user or developer. Organization admins and billing members already hold a role in every workspace. The API rejects adding them to a workspace or removing them from one.

The `anthropic_beta_claude_tag_*` resources manage Claude Tag in Slack for a Claude Enterprise organization. They take an Enterprise Admin API key, not the credentials under [Credentials for each resource](https://platform.claude.com/docs/en/cli-sdks-libraries/sdks/terraform/behavior#credentials-for-each-resource). Give them a configuration or a provider block of their own, pinned to the Claude Enterprise organization. If other provider blocks share the configuration, set `profile` in each. Otherwise, those blocks can pick up the Enterprise Admin API key from `ANTHROPIC_API_KEY` (see [Multiple identities](https://platform.claude.com/docs/en/cli-sdks-libraries/sdks/terraform/authentication#multiple-identities)). See [Manage Claude Tag with Terraform](https://platform.claude.com/docs/en/manage-claude/claude-tag-api/terraform).
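
A sketch of a shared configuration, assuming that `ANTHROPIC_API_KEY` holds the Enterprise Admin API key. The alias `enterprise` and the profile `team-developer` are hypothetical, and both organization IDs are placeholders.

```hcl
# No credential in this block, so it reads the Enterprise Admin API key
# from ANTHROPIC_API_KEY (assumed to be set in the environment).
provider "anthropic" {
  alias           = "enterprise"                           # Hypothetical alias
  organization_id = "22222222-2222-2222-2222-222222222222" # Placeholder Enterprise ID
}

# profile is set, so this block never picks up the Enterprise Admin API key.
provider "anthropic" {
  organization_id = "00000000-0000-0000-0000-000000000000" # Placeholder ID
  profile         = "team-developer"                       # Hypothetical profile
}
```

Each Claude Tag resource would then set `provider = anthropic.enterprise`.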

### Managed Agents resources

These resources set up Claude Managed Agents in the workspace that the provider acts in. You create them once, and they last across sessions. For the concepts, see the [Claude Managed Agents overview](https://platform.claude.com/docs/en/managed-agents/overview).

| Resource | `terraform destroy` | Pages that show it in Terraform |
| ----- | ----- | ----- |
| `anthropic_beta_agent` | Archives the agent permanently, and its deployments with it. To keep a deployment, first [move it to a new agent](https://platform.claude.com/docs/en/cli-sdks-libraries/sdks/terraform/operations#move-a-deployment-to-a-new-agent). | [Define your agent](https://platform.claude.com/docs/en/managed-agents/agent-setup), [Tools](https://platform.claude.com/docs/en/managed-agents/tools), [MCP connector](https://platform.claude.com/docs/en/managed-agents/mcp-connector), [Multiagent orchestration](https://platform.claude.com/docs/en/managed-agents/multiagent-orchestration) |
| `anthropic_beta_environment` | Deletes the environment. | [Cloud environment setup](https://platform.claude.com/docs/en/managed-agents/environments) |
| `anthropic_beta_vault` | Deletes the vault. | [Authenticate with vaults](https://platform.claude.com/docs/en/managed-agents/vaults) |
| `anthropic_beta_vault_credential` | Deletes the credential. | [Authenticate with vaults](https://platform.claude.com/docs/en/managed-agents/vaults) |
| `anthropic_skill` | Deletes the skill and all of its versions. | [Skills](https://platform.claude.com/docs/en/managed-agents/skills) |
| `anthropic_beta_memory_store` | Deletes the store, unless it’s [archived](https://platform.claude.com/docs/en/cli-sdks-libraries/sdks/terraform/behavior#deleted-or-archived-objects). | [Using agent memory](https://platform.claude.com/docs/en/managed-agents/memory) |
| `anthropic_beta_memory` | Deletes the document. | [Using agent memory](https://platform.claude.com/docs/en/managed-agents/memory) |
| `anthropic_beta_deployment` | Archives the deployment permanently, which ends its schedule. | [Scheduled deployments](https://platform.claude.com/docs/en/managed-agents/scheduled-deployments) |

Each `beta_` type calls a beta API. The provider sends any [beta header](https://platform.claude.com/docs/en/api/beta-headers) that every call to the API needs. To send another, such as one that a single argument needs, list it in the type’s `betas` argument, if it has one.

## Credentials for each resource

This table shows which credentials the resources on this page accept on the Claude API.

| Resources | Federation profile | Login | Workspace-scoped [Developer API key](https://platform.claude.com/docs/en/manage-claude/api-keys#key-types) | [Admin API key](https://platform.claude.com/docs/en/manage-claude/admin-api-keys) |
| ----- | ----- | ----- | ----- | ----- |
| [Managed Agents resources](https://platform.claude.com/docs/en/cli-sdks-libraries/sdks/terraform/behavior#managed-agents-resources) | [Rule with `workspace:developer`](https://platform.claude.com/docs/en/cli-sdks-libraries/sdks/terraform/authentication#run-terraform-from-a-pipeline). No other scope works. | With the default scopes, as [Run Terraform at a terminal](https://platform.claude.com/docs/en/cli-sdks-libraries/sdks/terraform/authentication#run-terraform-at-a-terminal) describes.<br />`--scope org:admin` replaces them. | Yes | No |
| [Organization resources](https://platform.claude.com/docs/en/cli-sdks-libraries/sdks/terraform/behavior#organization-resources): workspaces, workspace members, external keys, OpenTelemetry destinations, and organization user data sources | [Rule with `org:admin`](https://platform.claude.com/docs/en/cli-sdks-libraries/sdks/terraform/authentication#organization-credentials) | [`--scope org:admin`](https://platform.claude.com/docs/en/cli-sdks-libraries/sdks/terraform/authentication#organization-credentials) | No | Yes, but use an `org:admin` token to change workspace members, external keys, or OpenTelemetry destinations. |
| [Organization resources](https://platform.claude.com/docs/en/cli-sdks-libraries/sdks/terraform/behavior#organization-resources): service accounts, workspace service accounts, federation issuers, federation rules, and federation rule workspaces | [Rule with `org:admin`](https://platform.claude.com/docs/en/cli-sdks-libraries/sdks/terraform/authentication#organization-credentials) | [`--scope org:admin`](https://platform.claude.com/docs/en/cli-sdks-libraries/sdks/terraform/authentication#organization-credentials) | No | No. These endpoints need an `org:admin` token. |

In this table, a token from the [federation environment variables](https://platform.claude.com/docs/en/manage-claude/wif-reference#environment-variables) counts as a federation profile. A token in `ANTHROPIC_AUTH_TOKEN` or the block’s `auth_token` counts as the credential that it came from.

A login acts with your own role. To create, change, or destroy agents, deployments, vaults, vault credentials, or environments, you need at least a developer role. That role can be in the organization or in the workspace that the login acts in, where Workspace Limited Developer also counts. With a lower role, such as user or billing, you can read these resources, but the API refuses those changes. A login needs no developer role for memory stores and memories. For skills, it needs at least a developer role, even to read them. A [personal key](https://platform.claude.com/docs/en/manage-claude/api-keys#key-types) scoped to a workspace is limited by your role too, including on skills and on reading environments.

Some changes need the Claude Console even with `org:admin`, such as managing a federation rule that grants that scope. For the list, see [Permissions and constraints](https://platform.claude.com/docs/en/manage-claude/wif-admin-api#permissions-and-constraints).

If your federation profile or login lacks `org:admin`, the API returns “not found” for service accounts, workspace service accounts, and federation resources. You get the same answer if your login holds `org:admin` but the person it belongs to is no longer an organization admin. An API key gets a clear refusal instead.

If Terraform already manages any of these resources, it can’t tell whether they still exist. `terraform plan`, `terraform apply`, and `terraform destroy` stop with an error such as “Cannot tell whether the resource exists” and keep the resources in state.

To fix the error, give the provider block that manages the resources a credential with `org:admin`, and then run the command again. The credential’s user or service account needs the admin organization role. For instructions, see [Organization credentials](https://platform.claude.com/docs/en/cli-sdks-libraries/sdks/terraform/authentication#organization-credentials).

A [personal or service account key](https://platform.claude.com/docs/en/manage-claude/api-keys#key-types) scoped to the organization can’t manage Managed Agents resources through the provider. It also can’t manage service accounts, workspace service accounts, or federation resources. To manage workspaces, its user or service account needs the admin organization role. To change workspace members, external keys, or OpenTelemetry destinations, give the provider block a [credential with `org:admin`](https://platform.claude.com/docs/en/cli-sdks-libraries/sdks/terraform/authentication#organization-credentials) instead. If an apply replaces a destination’s credentials and the API refuses the key, the destination keeps the old ones. Its exports stop once your observability platform revokes them.

For such an organization-scoped key, the limit on Managed Agents resources doesn’t apply if the provider block sets [`workspace_id`](https://platform.claude.com/docs/en/cli-sdks-libraries/sdks/terraform/behavior#workspace-pin).
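
As a sketch, a block like this one could let an organization-scoped key manage Managed Agents resources in one workspace. The variable name `service_account_key` is hypothetical, and the IDs are placeholders.

```hcl
# Hypothetical variable that holds an organization-scoped key.
variable "service_account_key" {
  type      = string
  sensitive = true
}

provider "anthropic" {
  organization_id = "00000000-0000-0000-0000-000000000000" # Placeholder ID
  api_key         = var.service_account_key

  # For an organization-scoped key, this selects the workspace to act in.
  workspace_id = "wrkspc_00000000000000000000000" # Placeholder ID
}
```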

## Resources on each cloud platform

On Claude Models on Google Cloud (Anthropic managed) and Claude Platform on AWS, the provider block’s `workspace_id` names the workspace that the provider acts in, in place of `organization_id`. That workspace must exist before you run `terraform plan`. Your cloud’s IAM, not `workspace_id`, determines what your cloud credentials can reach.

### Claude Platform on AWS

On this platform, you can use the following resources from the tables under [Resources and what `terraform destroy` does](https://platform.claude.com/docs/en/cli-sdks-libraries/sdks/terraform/behavior#resources-and-what-terraform-destroy-does), along with any data sources they have:

* `anthropic_workspace`
* `anthropic_external_key`
* `anthropic_telemetry_destination`
* `anthropic_beta_agent`
* `anthropic_beta_environment`
* `anthropic_beta_vault`
* `anthropic_beta_vault_credential`
* `anthropic_skill`
* `anthropic_beta_memory_store`
* `anthropic_beta_memory`

You can also use these:

* `anthropic_beta_skill`
* `anthropic_beta_telemetry_destination`
* `anthropic_beta_workspace`
* `anthropic_compliance_settings`
* The `anthropic_models` data source

### Claude Models on Google Cloud (Anthropic managed)

On this platform, you can use the following resources from the tables under [Resources and what `terraform destroy` does](https://platform.claude.com/docs/en/cli-sdks-libraries/sdks/terraform/behavior#resources-and-what-terraform-destroy-does), along with any data sources they have:

* `anthropic_workspace`
* `anthropic_external_key`
* `anthropic_telemetry_destination`
* `anthropic_beta_agent`
* `anthropic_beta_environment`
* `anthropic_beta_vault`
* `anthropic_beta_vault_credential`
* `anthropic_skill`
* `anthropic_beta_memory_store`
* `anthropic_beta_memory`
* `anthropic_beta_deployment`

You can also use these:

* `anthropic_beta_skill`
* `anthropic_beta_telemetry_destination`
* `anthropic_beta_workspace`
* `anthropic_compliance_settings`
* The `anthropic_models` data source
* The `anthropic_rate_limits` data source
* The `anthropic_workspace_rate_limits` data source

### Claude Managed Agents on Amazon Bedrock

On this platform, you can use these resources and their data sources:

* `anthropic_beta_bedrock_agent`
* `anthropic_beta_bedrock_memory_store`
* `anthropic_beta_bedrock_memory`

Here, `workspace_id` names an Amazon Bedrock project, as [Claude Managed Agents on Amazon Bedrock](https://platform.claude.com/docs/en/cli-sdks-libraries/sdks/terraform/authentication#claude-managed-agents-on-amazon-bedrock) describes. `terraform destroy` archives an agent permanently and deletes a memory store or a memory. Agents and memory stores have [deletion protection](https://platform.claude.com/docs/en/cli-sdks-libraries/sdks/terraform/behavior#deletion-protection).

## Deletion protection

While `deletion_protection` is on, the provider stops with an error instead of destroying or replacing a resource. If `terraform destroy` or a deleted resource block would destroy a protected resource, the plan fails and nothing is destroyed. Resources such as `anthropic_workspace`, `anthropic_service_account`, `anthropic_federation_rule`, and `anthropic_skill` have this argument, and each one’s page on the [Terraform Registry](https://registry.terraform.io/providers/anthropics/anthropic/latest/docs) shows it. It defaults to `true`, including for a resource that you import or that an earlier provider build created.

The provider reads the setting from state, so one apply can’t both turn protection off and destroy the resource. For the same reason, and unlike `lifecycle { prevent_destroy = true }`, protection still holds after you delete the resource block. For the steps, see [Destroy or replace a protected resource](https://platform.claude.com/docs/en/cli-sdks-libraries/sdks/terraform/operations#destroy-or-replace-a-protected-resource).
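
The first of the two applies might look like this sketch. The resource name `team` is hypothetical, and the workspace’s other arguments are left out.

```hcl
resource "anthropic_workspace" "team" { # Hypothetical resource name
  # First apply: record false in state. Nothing is destroyed yet.
  deletion_protection = false

  # Other arguments omitted. See the resource's Registry page.
}
```

After that apply succeeds, delete the block and apply again, or run `terraform destroy`.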

### Forced replacements

Some changes to your configuration replace a resource. While protection is on, a plan that includes such a change fails.

Terraform doesn’t tell the provider when it forces a replacement through `-replace`, `replace_triggered_by`, or a tainted resource. While protection is on, the apply fails even if the plan ran without errors. Before the apply stops, it can destroy resources that depend on the protected resource. To turn protection off first, see [Destroy or replace a protected resource](https://platform.claude.com/docs/en/cli-sdks-libraries/sdks/terraform/operations#destroy-or-replace-a-protected-resource).
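
To illustrate, this sketch forces a replacement that the provider can’t see at plan time. It uses Terraform’s built-in `terraform_data` resource (Terraform 1.4 or later). The names `rotation` and `ci` are hypothetical, and the rule’s other arguments are left out.

```hcl
# Hypothetical counter that you bump to force a replacement.
variable "rotation" {
  type    = number
  default = 1
}

resource "terraform_data" "rotation" {
  input = var.rotation
}

resource "anthropic_federation_rule" "ci" {
  # deletion_protection is unset, so it defaults to true.
  # Other arguments omitted. See the resource's Registry page.

  lifecycle {
    # Changing var.rotation updates terraform_data.rotation, which makes
    # Terraform replace this rule.
    replace_triggered_by = [terraform_data.rotation]
  }
}
```

With protection still on, changing `rotation` can produce a clean plan, and the apply then fails.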

### Service account name clash

In a forced replacement of a service account that has `create_before_destroy`, Terraform creates the new account before it archives the old one. Two service accounts that aren’t archived can’t share a name, so creating the new account fails. Give the new account a different `name` in the apply that replaces the old one. To rename an account, see [Rename a service account](https://platform.claude.com/docs/en/cli-sdks-libraries/sdks/terraform/operations#rename-a-service-account).
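
A sketch of the configuration for the replacing apply, assuming that an earlier apply already turned deletion protection off. The resource name `ci` and both account names are hypothetical.

```hcl
resource "anthropic_service_account" "ci" {
  # Hypothetical names: the old account was "ci-deployer". A new name
  # avoids the clash while both accounts exist.
  name = "ci-deployer-v2"

  # Assumed to be false in state already, from an earlier apply.
  deletion_protection = false

  # Other arguments omitted. See the resource's Registry page.

  lifecycle {
    create_before_destroy = true
  }
}
```

You would then run `terraform apply -replace=anthropic_service_account.ci`.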

## Agent versions

Every change to an agent publishes a new version. The `version` attribute starts at 1 and increases with each apply that changes the agent. A session that names only the agent’s ID uses the latest version. A session that also names a version stays on that version.

## Multiagent settings

An agent’s `multiagent` argument takes an object whose one key is a dated type name: `multiagent = { multiagent_20261001 = { ... } }`. With the `multiagent_20261001` type, an agent can hand work to subagents, start workflow runs, and consult an advisor model. The type’s settings, `subagents`, `workflows`, and `advisor`, go inside the `multiagent_20261001` object. See [Multiagent orchestration](https://platform.claude.com/docs/en/managed-agents/multiagent-orchestration) for what each setting does.

`subagents.enabled.predefined_agents` lists the agents that the agent can delegate to, and `workflows.enabled.predefined_agents` lists the agents that a workflow can use. Both settings take the same shape: `subagents = { enabled = { predefined_agents = [...] } }`.

To turn a setting off, write `disabled = {}` inside it, as in `workflows = { disabled = {} }`. If you remove `subagents`, `workflows`, or `advisor` from your Terraform configuration, the agent keeps the value that it has.
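
Putting these shapes together, this sketch turns subagents on, turns workflows off, and leaves `advisor` unset. The agent names `lead` and `researcher` are hypothetical, and each agent’s other arguments are left out.

```hcl
resource "anthropic_beta_agent" "researcher" { # Hypothetical agent
  # Arguments omitted. See the resource's Registry page.
}

resource "anthropic_beta_agent" "lead" { # Hypothetical agent
  multiagent = {
    multiagent_20261001 = {
      # The lead agent can delegate to the researcher.
      subagents = {
        enabled = {
          predefined_agents = [
            { agent = { id = anthropic_beta_agent.researcher.id } },
          ]
        }
      }

      # Turned off explicitly. Removing this key would keep the current value.
      workflows = { disabled = {} }

      # advisor is unset, so an existing agent keeps the value that it has.
    }
  }

  # Other arguments omitted.
}
```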

### Entries that name an agent

An entry that names an agent takes the shape `{ agent = { id = ..., version = ... } }`. Each entry in either list determines which version of its agent runs:

* An entry such as `{ agent = { id = anthropic_beta_agent.researcher.id, version = anthropic_beta_agent.researcher.version } }` tracks the researcher, so an apply that changes the researcher also updates the list.
* An entry with only an `id` gets the agent’s latest version when you first apply the entry. It gets the latest version again whenever the entry’s position in the list changes, as when you add or remove an entry above it. It stays on its version when the agent gets a new one.
* An entry with a literal `version` stays pinned to that version.

A `{ self = {} }` entry lets the agent delegate to copies of itself.
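
This sketch lists one entry of each kind. The agent names are hypothetical and assumed to be declared elsewhere in the configuration, and the literal version `3` is an arbitrary value that assumes `version` is a number.

```hcl
resource "anthropic_beta_agent" "coordinator" { # Hypothetical agent
  multiagent = {
    multiagent_20261001 = {
      subagents = {
        enabled = {
          predefined_agents = [
            # Tracks the researcher: follows each apply that changes it.
            { agent = {
              id      = anthropic_beta_agent.researcher.id
              version = anthropic_beta_agent.researcher.version
            } },
            # ID only: latest version at first apply, or when its position changes.
            { agent = { id = anthropic_beta_agent.writer.id } },
            # Literal version (arbitrary value): stays pinned.
            { agent = { id = anthropic_beta_agent.reviewer.id, version = 3 } },
            # Copies of the coordinator itself.
            { self = {} },
          ]
        }
      }
    }
  }

  # Other arguments omitted. See the resource's Registry page.
}
```

Adding new entries at the end of the list keeps an ID-only entry’s position, and so its version, unchanged.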

## Skill files

`anthropic_skill` publishes a folder of files as a skill. Each `file` block sets `path`, the file’s path in the skill, and exactly one of these:

* `source`, the path of a file on disk. Binary files work.
* `content`, text written in the configuration.

Every `file` block’s `path` starts with the same top-level folder, and `SKILL.md` sits directly inside it, as in `my-skill/SKILL.md`. The folder’s name must match the `name` in the `SKILL.md` frontmatter.
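
A minimal sketch with one file of each kind. The display name, the description, and the `template.xlsx` file are hypothetical, and the file is assumed to exist next to the configuration.

```hcl
resource "anthropic_skill" "my_skill" {
  display_name = "My skill" # Hypothetical display name

  # Text written in the configuration. The frontmatter name matches the
  # top-level folder, my-skill.
  file {
    path    = "my-skill/SKILL.md"
    content = <<-EOT
      ---
      name: my-skill
      description: Fills in the team's report template.
      ---
      Use template.xlsx as the starting point for each report.
    EOT
  }

  # Hypothetical binary file read from disk.
  file {
    path   = "my-skill/template.xlsx"
    source = "${path.module}/template.xlsx"
  }
}
```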

Changing `display_name` or the `name` in `SKILL.md` replaces the skill, which deletes all of its versions. Turn off [deletion protection](https://platform.claude.com/docs/en/cli-sdks-libraries/sdks/terraform/behavior#deletion-protection) before you make either change.

### Skill versions

Each apply that changes a file publishes a new version, and `latest_version_id` shows the newest one. An agent that lists the skill in its `skills` argument without a `version` uses the latest version.

## Deployments

### Deployment versions

A deployment’s `agent` argument names the agent and, optionally, its version, as in `agent = { agent = { id = anthropic_beta_agent.reporter.id, version = anthropic_beta_agent.reporter.version } }`. With `version` set this way, an apply that changes the agent also moves the deployment to the new version. Without `version`, the deployment stays on its version when the agent gets a new one.
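
A sketch of both behaviors side by side. The deployment names `tracking` and `fixed` are hypothetical, and every other argument is left out.

```hcl
resource "anthropic_beta_agent" "reporter" {
  # Arguments omitted. See the resource's Registry page.
}

# Hypothetical deployment: moves to each new version that an apply publishes.
resource "anthropic_beta_deployment" "tracking" {
  agent = {
    agent = {
      id      = anthropic_beta_agent.reporter.id
      version = anthropic_beta_agent.reporter.version
    }
  }

  # Other arguments omitted.
}

# Hypothetical deployment: stays on its version when the agent changes.
resource "anthropic_beta_deployment" "fixed" {
  agent = { agent = { id = anthropic_beta_agent.reporter.id } }

  # Other arguments omitted.
}
```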

### Paused deployments

A run of an `anthropic_beta_deployment` can fail in a way that retrying won’t fix, such as when its environment or vault was archived or deleted. The API then pauses the deployment, and Terraform doesn’t resume it. The read-only `status` shows `paused`, with the reason in `paused_reason`. Fix the cause, and then unpause the deployment, as [Managing deployment lifecycle](https://platform.claude.com/docs/en/managed-agents/scheduled-deployments#managing-deployment-lifecycle) describes.
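
To notice a pause during routine runs, you could add a Terraform `check` block (Terraform 1.5 or later). This sketch assumes a hypothetical deployment named `nightly` elsewhere in the configuration, and it wraps `paused_reason` in `jsonencode` because it doesn’t assume that attribute’s type.

```hcl
check "deployment_not_paused" {
  assert {
    # Hypothetical deployment, declared elsewhere in the configuration.
    condition = anthropic_beta_deployment.nightly.status != "paused"

    # jsonencode turns the reason into a string, whatever its type.
    error_message = "Deployment paused: ${jsonencode(anthropic_beta_deployment.nightly.paused_reason)}"
  }
}
```

A failed `check` reports a warning and doesn’t block the plan or the apply.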

## Changes made outside Terraform

### Federation rules

A rule’s own `workspace_id` enables the rule in one workspace. Each `anthropic_federation_rule_workspace` enables the rule in one more workspace.

While `applies_to_all_workspaces` is `true`, a rule is enabled in every workspace, whatever its `workspace_ids` list holds. Creating or destroying an `anthropic_federation_rule_workspace` then only edits that list, and so do the changes in the following table.

To limit the rule to specific workspaces, set `applies_to_all_workspaces` to `false` and set the rule’s own `workspace_id` in the same apply. The rule is then enabled only in the workspaces on its `workspace_ids` list, which can hold more than the one that you set.
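
A sketch of that apply, in which the resource name `ci` is hypothetical, the workspace ID is a placeholder, and the rule’s other arguments are left out:

```hcl
resource "anthropic_federation_rule" "ci" { # Hypothetical resource name
  # Change both arguments in the same apply.
  applies_to_all_workspaces = false
  workspace_id              = "wrkspc_00000000000000000000000" # Placeholder ID

  # Other arguments omitted. See the resource's Registry page.
}

# Shows every workspace where the rule is now enabled, which can be more
# than the one set above.
output "ci_rule_workspaces" {
  value = anthropic_federation_rule.ci.workspace_ids
}
```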

| Change that someone makes outside Terraform | What Terraform does |
| ----- | ----- |
| Someone disables the rule in the workspace that an `anthropic_federation_rule_workspace` names. | The next `terraform plan` shows the change. The next `terraform apply` enables the rule in that workspace again. |
| Someone enables the rule in another workspace. | Terraform does nothing, so the rule stays enabled in that workspace. A plain `terraform plan` reports no changes. `terraform plan -refresh-only` shows the added workspace in the rule’s `workspace_ids` attribute. The next `terraform apply` saves the new list in state, so no later plan shows the change. |

The [Compliance API](https://platform.claude.com/docs/en/manage-claude/compliance-api) records each of these changes and who made it.

### Skill versions published elsewhere

If someone publishes a version of a managed skill outside Terraform, the next plan shows a “Skill changed outside Terraform” warning. The plan can’t show what changed in the skill’s files. Terraform proposes to publish your declared files as a new version, and the next apply does that. See [Skills](https://platform.claude.com/docs/en/managed-agents/skills).

### Memory documents that agents edit

Because agents edit documents during sessions, a configuration that also manages a document’s content can overwrite their edits. For documents that agents own, add `lifecycle { ignore_changes = [content] }` to their `anthropic_beta_memory` resources. See [Using agent memory](https://platform.claude.com/docs/en/managed-agents/memory).
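
A minimal sketch that seeds a document once and then leaves it to agents. The resource name `notes` and the seed text are hypothetical, and the document’s other arguments are left out.

```hcl
resource "anthropic_beta_memory" "notes" { # Hypothetical resource name
  # Hypothetical seed text, used when Terraform creates the document.
  content = "No notes yet."

  # Other arguments omitted. See the resource's Registry page.

  lifecycle {
    # Don't plan updates to content, so agents' edits survive later applies.
    ignore_changes = [content]
  }
}
```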

### Deleted or archived objects

If someone deletes or archives an object outside Terraform, the next plan warns that the object is gone and proposes to create it again. For service accounts, workspace service accounts, and federation resources, a federation profile or login without `org:admin` gets an error instead. See [Credentials for each resource](https://platform.claude.com/docs/en/cli-sdks-libraries/sdks/terraform/behavior#credentials-for-each-resource).

Terraform stops managing a memory store that someone archives. `terraform destroy` then succeeds, but leaves the store and any documents still in it. To delete them, [list stores](https://platform.claude.com/docs/en/managed-agents/memory#list-stores) with `include_archived` to find the store’s ID, and then [delete the store](https://platform.claude.com/docs/en/api/beta/memory_stores/delete) through the API.

## State and plan output

Apart from write-only arguments, Terraform stores everything you configure in its state in plain text. Plan output shows the same values, including in pull-request comments and CI logs. Marking a value as sensitive hides it from plan output, but Terraform still stores it in state.

For organization resources, state holds:

* The layout of your workspaces and service accounts
* Your federation issuers and rules
* The identifiers of your encryption keys
* Your OpenTelemetry destinations’ endpoint URLs and header names
* Members’ names, emails, and roles, if you use the `anthropic_organization_user` or `anthropic_organization_users` data source

It holds no secrets, but it shows which people and which service accounts can act in your organization.

For Managed Agents resources, state holds agent system prompts, custom tool schemas, memory content, and skill files written as `content`. For a skill file given as `source`, state stores only its hash. Vault credential secrets and a deployment’s GitHub repository token are the exceptions: they’re write-only arguments.

### Write-only arguments

The secret arguments of an `anthropic_beta_vault_credential`, such as `token_wo` and `secret_value_wo`, are write-only. Terraform sends a write-only value to the API but never stores it in state or plans. Declare the variables that supply these arguments with `ephemeral = true`, as [Keep state and plans safe](https://platform.claude.com/docs/en/cli-sdks-libraries/sdks/terraform/operations#keep-state-and-plans-safe) explains.

Terraform can’t detect when a write-only value changes, because it doesn’t store the value and the API never returns secrets.

Each write-only argument has a companion `_wo_version` argument, such as `token_wo_version`. To send a new value, for example after you rotate a secret, change its `_wo_version`.
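
A sketch of the pattern, which needs Terraform 1.11 or later for write-only arguments. The names `mcp_token` and `tracker` are hypothetical. `token_wo` and `token_wo_version` go inside the `static_bearer` object of the `auth` argument.

```hcl
# Hypothetical variable. ephemeral keeps the value out of state and plans.
variable "mcp_token" {
  type      = string
  sensitive = true
  ephemeral = true
}

resource "anthropic_beta_vault_credential" "tracker" {
  auth = {
    static_bearer = {
      token_wo = var.mcp_token

      # Change it from 1 to 2 after you rotate the
      # secret, so that the next apply sends the new token.
      token_wo_version = 1
    }
  }

  # Other arguments omitted. See the resource's Registry page.
}
```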

### Vault credentials

The API matches a vault credential to an agent’s MCP server by URL alone, so the credential’s `mcp_server_url` must be the same URL as the agent’s `mcp_servers` entry. Where a service supports OAuth, prefer an `mcp_oauth` credential with a refresh token over a long-lived static token.

## Error messages

When the API returns an error, the provider reports its message, its type, the endpoint, and the request ID. To report a problem, [open an issue in the provider’s GitHub repository](https://github.com/anthropics/terraform-provider-anthropic/issues), and include the request ID.

## Semantic versioning

The provider generally follows [Semantic Versioning 2.0.0](https://semver.org/spec/v2.0.0.html) conventions. Some backward-incompatible changes can ship in a minor version. Because the provider is in beta, resource types and their arguments can also change in ways that require updates to your configuration. [Commit your lock file](https://platform.claude.com/docs/en/cli-sdks-libraries/sdks/terraform/operations#pin-the-providers-release), so that you choose when to take a new release.
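
Because a minor version can break compatibility, you might also constrain the provider to patch releases. In this sketch, the source address follows the provider’s Registry URL, and the version constraint is the one in the provider’s README.

```hcl
terraform {
  required_providers {
    anthropic = {
      source = "anthropics/anthropic"

      # With three parts, ~> allows only patch
      # releases: 0.5.2 matches, 0.6.0 doesn't.
      version = "~> 0.5.1"
    }
  }
}
```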