---
title: Operate the Terraform provider
url: https://platform.claude.com/docs/en/cli-sdks-libraries/sdks/terraform/operations
description: "Tasks for after the first apply: import existing resources, keep state and plans safe, and turn on logs."
---

## Pin the provider’s release

The first `terraform init` selects the newest release that your version constraints allow, and records it in `.terraform.lock.hcl`. Commit that file, so that every machine uses the same release until you run `terraform init -upgrade`.
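
The lock file fixes the exact release, and a `version` constraint limits how far an upgrade can move it. This minimal sketch shows one in the root module.

```hcl
terraform {
  required_providers {
    anthropic = {
      source = "anthropics/anthropic"

      # "~> 0.5.1" allows 0.5.1 and later 0.5.x releases, but not 0.6.0.
      version = "~> 0.5.1"
    }
  }
}
```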

## Use the provider in a module

Any module that uses the provider’s resources or data sources needs `source = "anthropics/anthropic"` in its own `required_providers` block. Without it, Terraform searches for `hashicorp/anthropic`, and `terraform init` fails.
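
As a minimal sketch, a child module declares only where the provider comes from. The file path in the comment is hypothetical.

```hcl
# modules/example/versions.tf (hypothetical path)
terraform {
  required_providers {
    anthropic = {
      # Without this line, Terraform assumes hashicorp/anthropic.
      source = "anthropics/anthropic"
    }
  }
}
```

The `provider` block usually stays in the root module, and child modules inherit its default configuration.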

## Destroy or replace a protected resource

To destroy or replace a protected resource, first set `deletion_protection = false` and apply that change on its own.

Then destroy or replace the resource. After a replacement, set `deletion_protection = true` again, and apply. [Deletion protection](https://platform.claude.com/docs/en/cli-sdks-libraries/sdks/terraform/behavior#deletion-protection) explains why turning protection off needs its own apply.
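
This sketch shows one way to sequence a replacement, by driving the argument from a variable. The label `example` and the variable `protect_agent` are names chosen for illustration. Check the `anthropic_beta_agent` reference page for its required arguments.

```hcl
# Hypothetical variable that toggles protection without an edit to the resource.
variable "protect_agent" {
  type    = bool
  default = true
}

# Other required arguments are omitted.
resource "anthropic_beta_agent" "example" {
  deletion_protection = var.protect_agent
}

# Run three separate applies:
#   1. terraform apply -var protect_agent=false
#   2. terraform apply -var protect_agent=false -replace=anthropic_beta_agent.example
#   3. terraform apply   (the default of true turns protection on again)
```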

## Refactor without archiving

To change a resource’s address, use a `moved` block. To stop managing a resource without archiving it, use a `removed` block that contains `lifecycle { destroy = false }`. Add `lifecycle { prevent_destroy = true }` to anything that a mistaken plan must never archive.
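
This minimal sketch shows all three constructs on workspaces. The labels `research`, `research_team`, and `legacy` are hypothetical, and the `name` argument is an assumption. `removed` blocks need Terraform 1.7 or later.

```hcl
# New address for an existing workspace. The name argument is assumed.
resource "anthropic_workspace" "research_team" {
  name = "Research"

  lifecycle {
    # Any plan that would destroy this resource fails.
    prevent_destroy = true
  }
}

# Moves the state entry to the new address instead of replacing the workspace.
moved {
  from = anthropic_workspace.research
  to   = anthropic_workspace.research_team
}

# Drops a workspace from state and leaves it in place.
# Delete its resource block in the same change.
removed {
  from = anthropic_workspace.legacy

  lifecycle {
    destroy = false
  }
}
```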

A `moved` block can’t change a resource’s type: the plan stops with `Unable to Move Resource State`. To change a workspace from `anthropic_workspace` to `anthropic_beta_workspace`, follow the steps on the [`anthropic_beta_workspace`](https://registry.terraform.io/providers/anthropics/anthropic/latest/docs/resources/beta_workspace) reference page.

## Rename a service account

Renaming a service account replaces it. To rename one that a federation rule targets:

1. Add `lifecycle { create_before_destroy = true }` to the service account.
2. Turn off [deletion protection](https://platform.claude.com/docs/en/cli-sdks-libraries/sdks/terraform/behavior#deletion-protection) on the service account, and apply that change on its own.
3. Change the account’s name, and apply.
4. Set `deletion_protection = true` again, and apply.

With `create_before_destroy`, Terraform creates the new account and updates the rule before it archives the old account.
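
This sketch shows the service account as it might look at step 3. The resource type `anthropic_service_account`, the label `ci`, the `name` argument, and its values are assumptions, so check the reference page for the real names.

```hcl
# Assumed resource type, label, and name argument. Other arguments are omitted.
resource "anthropic_service_account" "ci" {
  name                = "ci-deployer" # step 3: changed from "ci-runner"
  deletion_protection = false         # step 2: applied earlier; step 4 sets it to true

  lifecycle {
    create_before_destroy = true # step 1
  }
}
```

Terraform can update the rule only if the rule refers to the account through an expression, such as the account’s `id` attribute, rather than a hard-coded ID.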

## Move a deployment to a new agent

Destroying or replacing an agent permanently archives all of [its deployments](https://platform.claude.com/docs/en/managed-agents/scheduled-deployments), and the plan doesn’t show that side effect. The deployments are archived even if the same apply points them at a new agent, because by default Terraform destroys the old agent first. To keep the deployments, use two applies:

1. Add a resource block for the new agent.
2. Point each deployment’s [`agent` argument](https://platform.claude.com/docs/en/cli-sdks-libraries/sdks/terraform/behavior#deployment-versions) at the new agent. If the argument sets `version`, change that too.
3. Turn off [deletion protection](https://platform.claude.com/docs/en/cli-sdks-libraries/sdks/terraform/behavior#deletion-protection) on the old agent, and apply.
4. After that apply succeeds, remove the old agent’s resource block, and apply again.
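
The configuration for the first apply can be sketched as follows. Check each reference page before you adapt it.

```hcl
# Other required arguments are omitted.

# Step 3: keep the old agent for now, with protection off.
# Step 4 removes this block in a second apply.
resource "anthropic_beta_agent" "old" {
  deletion_protection = false
}

# Step 1: add the new agent alongside the old one.
resource "anthropic_beta_agent" "new" {
  deletion_protection = true
}

# Step 2: point the deployment at the new agent.
resource "anthropic_beta_deployment" "nightly" {
  agent = {
    agent = {
      id      = anthropic_beta_agent.new.id
      version = anthropic_beta_agent.new.version # only if the deployment sets a version
    }
  }
}
```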

## Attach an encryption key to a workspace

Once you attach a key to a workspace, you can’t detach or replace it.

[Grant Anthropic access to the key](https://platform.claude.com/docs/en/manage-claude/cmek#set-it-up) before you attach it to a workspace. How you attach it depends on the platform that your provider block uses, not on where the key lives:

* On the Claude API, apply the `anthropic_external_key` resource on its own and [validate the key](https://platform.claude.com/docs/en/manage-claude/cmek-admin-api#create-validate-attach). Then set `external_key_id` on the `anthropic_workspace`.
* On Claude Platform on AWS, declare the `anthropic_external_key` resource, and set `external_key_id` on an `anthropic_workspace`. Attaching checks the key, as [Set up CMEK on Claude Platform on AWS](https://platform.claude.com/docs/en/manage-claude/cmek-claude-platform-on-aws#register-the-key-with-anthropic) describes.
* On Claude Models on Google Cloud (Anthropic managed), apply the `anthropic_external_key` resource. Then verify the key and attach it in the Claude Console, as [Set up CMEK with Google Cloud KMS](https://platform.claude.com/docs/en/manage-claude/cmek-google-cloud-kms#register-the-key-with-anthropic) describes.
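
For the Claude API path, this minimal sketch shows the final configuration. The labels are examples. The key’s arguments, such as `provider_config`, are omitted.

```hcl
# First apply: create only this resource, and then validate the key.
resource "anthropic_external_key" "main" {
  # provider_config and any other required arguments are omitted.
}

resource "anthropic_workspace" "regulated" {
  name = "Regulated data"

  # Second apply: add this line after the key passes validation.
  # You can't detach or replace the key afterward.
  external_key_id = anthropic_external_key.main.id
}
```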

Once any workspace uses an `anthropic_external_key`, you can’t change that resource’s `provider_config`. To use a different key, create a new workspace with it, as [Change keys or stop using CMEK](https://platform.claude.com/docs/en/manage-claude/cmek-key-lifecycle#change-keys) describes.

## Import existing resources

You can import every resource that [How the Terraform provider behaves](https://platform.claude.com/docs/en/cli-sdks-libraries/sdks/terraform/behavior#resources-and-what-terraform-destroy-does) lists. Each resource’s reference page on the [Terraform Registry](https://registry.terraform.io/providers/anthropics/anthropic/latest/docs) shows its import ID. Add an `import` block, and then generate the resource block:

```hcl
import {
  to = anthropic_workspace.research
  id = "wrkspc_01AbCdEf23GhIj"
}
```

```bash
terraform plan -generate-config-out=generated.tf
```

The generated configuration omits some values of the resources that you import:

* Secrets, which can’t be imported. They go in the write-only arguments of vault credentials and of a deployment’s GitHub repository. Those arguments’ names end in `_wo`.
* Skill files, which can’t be imported. They go in each skill’s `file` blocks.
* URLs, which are sensitive, so the generated configuration leaves them `null`. They go in each agent’s `mcp_servers`, and in vault credentials’ `mcp_server_url` and `token_endpoint`.

Add these values to `generated.tf`.

An imported `anthropic_beta_telemetry_destination` keeps the request headers it sends to your observability platform, such as the platform’s API key. The generated configuration doesn’t have `headers_wo`, because the API never returns the header values. To manage them in Terraform, set `headers_wo` and a new `headers_wo_version` in the same apply.
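
This sketch shows the two arguments set together. It assumes that `headers_wo` takes a map of strings and `headers_wo_version` takes a number. The label, the variable, and the header name are hypothetical. Write-only arguments need Terraform 1.11 or later.

```hcl
# Hypothetical variable. ephemeral = true keeps the value out of saved plans and state.
variable "observability_api_key" {
  type      = string
  sensitive = true
  ephemeral = true
}

resource "anthropic_beta_telemetry_destination" "main" {
  # Keep the arguments that Terraform generated. They are omitted here.

  # Assumed map type. The header name is hypothetical.
  headers_wo = {
    "x-api-key" = var.observability_api_key
  }

  # Assumed number type. Change it whenever the header values change.
  headers_wo_version = 1
}
```

Terraform doesn’t store write-only values, so it can’t detect when they change. The version argument gives the plan something to compare.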

After you fill in the missing values, run `terraform plan` to check the result, and run `terraform apply` to finish the import.

## Recover after a failed create

To avoid duplicates, the provider doesn’t retry most creates after a server error or a dropped connection. After either failure, or after an interrupted apply, the object might exist but be missing from Terraform state.

Check for the object, and if it exists, import it as [Import existing resources](https://platform.claude.com/docs/en/cli-sdks-libraries/sdks/terraform/operations#import-existing-resources) describes. If you don’t import it, the next apply can create a duplicate or fail.
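
After a failed create, the resource block is already in your configuration, so you don’t need to generate one. This minimal sketch assumes a workspace whose create failed. The ID is a placeholder for the ID of the object that you found.

```hcl
# The block whose create failed, left unchanged.
resource "anthropic_workspace" "research" {
  name = "Research"
}

# Adopts the existing object instead of creating a second one.
import {
  to = anthropic_workspace.research
  id = "wrkspc_01AbCdEf23GhIj" # placeholder ID
}
```

Before you apply, check that the plan imports the resource rather than adding it.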

## Keep state and plans safe

* Store state in an encrypted, versioned, access-logged, access-controlled remote backend with locking, readable only by the pipeline that applies it. For example, use S3 with a KMS key and least-privilege IAM, GCS with a customer-managed key, or HCP Terraform.
* Never commit `.tfstate` files, and treat saved plans, and any state or plan artifacts in CI, as secrets.
* Declare the variables that supply write-only arguments with `ephemeral = true`, because a saved plan records the value of every variable that isn’t ephemeral.
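
This minimal sketch covers the S3 option and an ephemeral variable. The bucket, state key, region, KMS key ARN, and variable name are placeholders. `use_lockfile` and `ephemeral` need Terraform 1.10 or later.

```hcl
terraform {
  backend "s3" {
    # Placeholder values.
    bucket     = "example-terraform-state"
    key        = "anthropic/terraform.tfstate"
    region     = "us-east-1"
    kms_key_id = "arn:aws:kms:us-east-1:111122223333:key/EXAMPLE-KEY-ID"

    encrypt      = true # server-side encryption of the state object
    use_lockfile = true # state locking through a lock file in the bucket
  }
}

# Hypothetical variable that supplies a write-only (_wo) argument.
variable "vault_credential_secret" {
  type      = string
  sensitive = true # redacted in CLI output
  ephemeral = true # not recorded in saved plans or state
}
```

Versioning, access logging, and access control are settings on the bucket and in IAM, not in the `backend` block. Because a saved plan doesn’t record an ephemeral variable, supply its value again when you apply the plan.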

HashiCorp’s [Manage sensitive data](https://developer.hashicorp.com/terraform/language/manage-sensitive-data) guide covers the rest.

## Start a session from Terraform outputs

Sessions aren’t resources. To start sessions on a schedule, use a [scheduled deployment](https://platform.claude.com/docs/en/cli-sdks-libraries/sdks/terraform/behavior#deployments) instead.

A session needs the agent’s `id` and the `environment_id`. It can also name the agent’s `version`, the `vault_ids`, and any memory stores to mount as `resources`. Output those values from your configuration.
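
As a minimal sketch, the outputs might look like this. The `main` labels on the `anthropic_beta_agent`, `anthropic_beta_environment`, and `anthropic_beta_vault` resources are examples, so substitute the addresses in your configuration.

```hcl
# Required to start a session.
output "agent_id" {
  value = anthropic_beta_agent.main.id
}

output "environment_id" {
  value = anthropic_beta_environment.main.id
}

# Optional.
output "agent_version" {
  value = anthropic_beta_agent.main.version
}

output "vault_ids" {
  value = [anthropic_beta_vault.main.id]
}
```

Read a single value with `terraform output -raw agent_id`, and a list with `terraform output -json vault_ids`.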

The [`managed-agents/coding-agent`](https://github.com/anthropics/terraform-provider-anthropic/tree/main/examples/managed-agents/coding-agent) example renders the whole request body as a `session_request` output. Run `terraform output -raw session_request` to print a body that you can pass to the SDK’s method for creating a session. See [Start a session](https://platform.claude.com/docs/en/managed-agents/sessions).

## Catch changes made outside Terraform

To catch drift, run both `terraform plan` and `terraform plan -refresh-only` on a schedule. The refresh-only plan shows [a federation rule that someone enabled in another workspace](https://platform.claude.com/docs/en/cli-sdks-libraries/sdks/terraform/behavior#federation-rules), but only if no `terraform apply` has run since the change.

## Turn on logs

To log every request and response, set `TF_LOG_PROVIDER=DEBUG`. Terraform writes logs to standard error, so redirect that stream to save them:

```bash
TF_LOG_PROVIDER=DEBUG terraform apply 2> provider.log
```

In logged API requests and responses, the provider redacts its own credentials and every field that the schema marks as sensitive. A secret can still appear elsewhere, such as in another field or an error message, so check the log before you share it.