---
title: Terraform provider
url: https://platform.claude.com/docs/en/cli-sdks-libraries/sdks/terraform
description: Install the Anthropic Terraform provider, sign in, and apply a first configuration.
---

The Anthropic Terraform provider manages Claude Platform resources as code, so changes to those resources go through the same review, plan, and apply workflow as your other infrastructure.

<Note>
  The Terraform provider is in beta. Resource types and their arguments can change during the beta. [Commit your lock file](https://platform.claude.com/docs/en/cli-sdks-libraries/sdks/terraform/operations#pin-the-providers-release) to choose when you adopt the changes.
</Note>
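
One way to work with the lock file is sketched here, assuming that your configuration lives in a Git repository and that `terraform init` has already written `.terraform.lock.hcl`. The function names and the commit message are hypothetical:

```bash
# Hypothetical helper: commits only the lock file, which records the
# provider release that `terraform init` selected.
commit_lock_file() {
  git add .terraform.lock.hcl &&
    git commit -m "Pin the provider release" -- .terraform.lock.hcl
}

# Hypothetical helper: selects the newest allowed provider release,
# rewrites the lock file, and previews the effect on your resources.
upgrade_provider() {
  terraform init -upgrade && terraform plan
}
```

With the lock file committed, a plain `terraform init` keeps installing the recorded release. Run `upgrade_provider` when you want a newer one, review the plan, and then run `commit_lock_file`.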

## Requirements

* [Terraform 1.11 or later](https://developer.hashicorp.com/terraform/install)
* The [`ant` CLI](https://platform.claude.com/docs/en/cli-sdks-libraries/cli/quickstart#installation)
* For Managed Agents resources, an organization with access to [Claude Managed Agents](https://platform.claude.com/docs/en/managed-agents/overview)
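
To check the Terraform requirement from a script, you could use something like this sketch. It assumes that the first line of `terraform version` has the form `Terraform v1.11.0`, and the function name is hypothetical:

```bash
# Hypothetical helper: succeeds when Terraform is 1.11 or later.
terraform_is_supported() {
  # Assumption: the first line looks like "Terraform v1.11.0".
  version=$(terraform version | sed -n '1s/^Terraform v//p')
  [ -n "$version" ] || return 1

  major=${version%%.*}
  rest=${version#*.}
  minor=${rest%%.*}

  # Compare as numbers, so that 1.9 counts as older than 1.11.
  [ "$major" -gt 1 ] || { [ "$major" -eq 1 ] && [ "$minor" -ge 11 ]; }
}
```

For example, `terraform_is_supported || echo "Upgrade Terraform"` prints a reminder only on an older release.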

## Add the provider block

`terraform init` installs the provider from the [Terraform Registry](https://registry.terraform.io/providers/anthropics/anthropic/latest/docs), using the source address in your configuration.

In an empty directory, create `main.tf` with a `terraform` block, a variable for your organization ID, and a `provider` block:

```hcl
terraform {
  required_providers {
    anthropic = {
      source = "anthropics/anthropic"
    }
  }
}

variable "organization_id" {
  type = string
}

# Pins this configuration to one organization. Every plan verifies
# that the credentials belong to it, and refuses to proceed otherwise.
provider "anthropic" {
  organization_id = var.organization_id
}
```

`anthropics/anthropic` is the only official source address for this provider. A provider runs with access to your Anthropic credentials, and one installed from any other address could read them.
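
A minimal way to confirm the address is to read it back from the lock file. This sketch assumes the default registry host, `registry.terraform.io`, and the function name is hypothetical:

```bash
# Hypothetical helper: succeeds only when the official address is the
# sole provider named "anthropic" in the lock file.
check_provider_source() {
  # Collect every locked provider address that ends in "/anthropic".
  found=$(sed -n 's|^provider "\(.*/anthropic\)" {$|\1|p' .terraform.lock.hcl)

  # Assumption: the provider comes from the default registry host.
  [ "$found" = "registry.terraform.io/anthropics/anthropic" ]
}
```

Run `check_provider_source` after `terraform init` and before a command that starts the provider, such as `terraform plan`.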

## Add an environment and an agent

This example is based on [`managed-agents/quickstart`](https://github.com/anthropics/terraform-provider-anthropic/tree/main/examples/managed-agents/quickstart) in the provider’s repository. It creates an environment with [limited networking](https://platform.claude.com/docs/en/managed-agents/environments#networking) and an agent with web search and web fetch turned off, and it outputs the IDs that a session needs.

Add these blocks to `main.tf`:

```hcl
# Where the agent's tools run: an isolated cloud container. Limited
# networking with package managers allowed lets it reach package
# registries and code hosts only.
resource "anthropic_beta_environment" "sandbox" {
  name        = "quickstart"
  description = "Cloud sandbox for the quickstart agent."

  config = {
    cloud = {
      networking = {
        limited = {
          allow_package_managers = true
        }
      }
    }
  }
}

# An agent bundles a model, a system prompt, and tools. Every change
# publishes a new server-side version, and `version` is exported for
# pinning.
resource "anthropic_beta_agent" "assistant" {
  name        = "quickstart-assistant"
  description = "General-purpose assistant with the built-in toolset."

  model = {
    id = "claude-opus-5-6"
  }

  system = "You are a concise, careful assistant."

  # The environment's limited networking applies to web search and web
  # fetch too. With no `allowed_hosts`, they would return no pages or
  # search results, so they're turned off.
  tools = [
    {
      agent_toolset_20260401 = {
        configs = [
          { web_search = { enabled = false } },
          { web_fetch = { enabled = false } },
        ]
      }
    },
  ]
}

output "agent_id" {
  value = anthropic_beta_agent.assistant.id
}

output "environment_id" {
  value = anthropic_beta_environment.sandbox.id
}
```
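
Because argument names can change during the beta, it can help to check the file against the installed provider’s schema before you plan. A minimal sketch, with a hypothetical function name:

```bash
# Hypothetical helper: installs the provider, then checks the
# configuration's syntax and arguments against the provider's schema.
# Validation runs only if the install succeeds.
check_configuration() {
  terraform init -input=false && terraform validate
}
```

`terraform validate` checks the configuration only. It doesn’t compare it with the resources in your organization, which is what a plan does.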

## Sign in and apply

In a terminal, sign in with `ant auth login`. This command saves your login in a profile (a named configuration file), and the provider uses that profile. If your shell exports `ANTHROPIC_API_KEY` or `ANTHROPIC_AUTH_TOKEN`, remove the variable with `unset`, because either one overrides a login, as the [lookup order](https://platform.claude.com/docs/en/cli-sdks-libraries/sdks/terraform/behavior#credential-lookup-order) shows.

Find your organization ID on the [Organization settings](https://platform.claude.com/settings/organization) page in the Claude Console, or in the output of `ant auth status`. Replace the placeholder in these commands with that ID. Terraform reads `TF_VAR_organization_id` as the value of the `organization_id` variable:
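
For example, this sketch removes whichever of the two variables your shell exports, and prints only its name, never its value. The function name is hypothetical:

```bash
# Hypothetical helper: clears the variables that override a login.
unset_credential_overrides() {
  for name in ANTHROPIC_API_KEY ANTHROPIC_AUTH_TOKEN; do
    # `printenv` sees only exported variables, the ones Terraform inherits.
    if printenv "$name" > /dev/null; then
      echo "Unsetting $name"
      unset "$name"
    fi
  done
}
```

`unset` affects the current shell only. If a startup file such as `~/.bashrc` exports the variable, a new terminal sets it again.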

```bash
ant auth login
export TF_VAR_organization_id="00000000-0000-0000-0000-000000000000"

terraform init
terraform plan
terraform apply
```
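
Once the apply finishes, a script can read the two outputs from state. This sketch uses the `agent_id` and `environment_id` outputs from `main.tf`; the function name and the printed format are hypothetical:

```bash
# Hypothetical helper: prints the IDs that a session needs.
print_session_ids() {
  # `-raw` prints a string output without quotes.
  agent_id=$(terraform output -raw agent_id) || return 1
  environment_id=$(terraform output -raw environment_id) || return 1

  printf 'agent_id=%s\nenvironment_id=%s\n' "$agent_id" "$environment_id"
}
```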

## Check for no changes

After the apply, run `terraform plan` once more. It should report `No changes`. If it proposes changes that you didn’t make, [report it as a bug](https://github.com/anthropics/terraform-provider-anthropic/issues).
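
To run the same check from a script, one option is Terraform’s `-detailed-exitcode` flag, which exits with `0` for no changes, `1` for an error, and `2` for proposed changes. In this sketch, the function name and messages are hypothetical:

```bash
# Hypothetical helper: reports the plan's result and returns its exit code.
check_no_changes() {
  code=0
  # Hide the plan text. Errors still appear, because they go to stderr.
  terraform plan -detailed-exitcode -input=false > /dev/null || code=$?

  case "$code" in
    0) echo "No changes" ;;
    2) echo "The plan proposes changes" ;;
    *) echo "The plan failed" ;;
  esac
  return "$code"
}
```

`-input=false` makes the plan fail instead of prompting when `TF_VAR_organization_id` isn’t set.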

## Clean up

[Deletion protection](https://platform.claude.com/docs/en/cli-sdks-libraries/sdks/terraform/behavior#deletion-protection) is on by default, so `terraform destroy` stops with an error until you turn it off. To remove what you created:

1. Add `deletion_protection = false` to both resource blocks, and run `terraform apply`.
2. Run `terraform destroy`. This deletes the environment and [archives the agent](https://platform.claude.com/docs/en/cli-sdks-libraries/sdks/terraform/behavior#managed-agents-resources).
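
These steps can be sketched as one function. Instead of editing `main.tf`, it uses a Terraform override file, whose arguments Terraform merges into the resource blocks of the same name. The file name `cleanup_override.tf` and the function name are hypothetical:

```bash
# Hypothetical helper: turns off deletion protection, then destroys.
clean_up() {
  # Terraform treats a file whose name ends in `_override.tf` as an override.
  cat > cleanup_override.tf <<'EOF'
resource "anthropic_beta_environment" "sandbox" {
  deletion_protection = false
}

resource "anthropic_beta_agent" "assistant" {
  deletion_protection = false
}
EOF

  # Apply first, so that protection is off before the destroy runs.
  # The override file is removed only after both commands succeed.
  terraform apply && terraform destroy && rm cleanup_override.tf
}
```

Both Terraform commands still ask for confirmation. Because `main.tf` doesn’t change, resources that you create from it later keep deletion protection on.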

## Additional resources

* [Authenticate the Terraform provider](https://platform.claude.com/docs/en/cli-sdks-libraries/sdks/terraform/authentication): pipelines, terminals, and several identities
* [Example: a team’s workspace and CI identity](https://platform.claude.com/docs/en/cli-sdks-libraries/sdks/terraform/authentication#example-a-teams-workspace-and-ci-identity): organization resources, and the sign-in that they need
* [Organization resources](https://platform.claude.com/docs/en/cli-sdks-libraries/sdks/terraform/behavior#organization-resources): each resource, and what destroy does to it
* [Managed Agents resources](https://platform.claude.com/docs/en/cli-sdks-libraries/sdks/terraform/behavior#managed-agents-resources): each resource, and the Managed Agents pages that show it in Terraform
* [Operate the Terraform provider](https://platform.claude.com/docs/en/cli-sdks-libraries/sdks/terraform/operations): tasks after the first apply, such as imports, safe state, and logs
* [How the Terraform provider behaves](https://platform.claude.com/docs/en/cli-sdks-libraries/sdks/terraform/behavior): credentials, what destroy does, and what state holds
* [GitHub repository](https://github.com/anthropics/terraform-provider-anthropic)
* [Terraform Registry](https://registry.terraform.io/providers/anthropics/anthropic/latest/docs)
